---
title: Claude Sonnet 5.6
url: https://platform.claude.com/docs/en/models/sonnet-5-6/overview
description: "Claude Sonnet 5.6 at a glance: what it's for, model IDs on every platform, context window, output limits, pricing, availability, and the guides and resources for building with it."
---

**Latest.** Released December 21, 2026.

The best combination of speed and intelligence.

Model ID: `claude-sonnet-5-6`

Context window: 1M tokens · Max output: 128K tokens · Input pricing: $2 / MTok · Output pricing: $10 / MTok

[Announcement](https://www.anthropic.com/claude-opus-5-6-and-sonnet-5-6) · [What’s new](https://platform.claude.com/docs/en/models/sonnet-5-6/whats-new-sonnet-5-6) · [Migration guide](https://platform.claude.com/docs/en/models/sonnet-5-6/migration-guide)

Let Claude help you build with Claude Sonnet 5.6. Each of these prompts uses the `/claude-api` command.

Migrate an existing project:

```text
/claude-api migrate this project to claude-sonnet-5-6
```

Check what would break:

```text
/claude-api list what breaks moving to claude-sonnet-5-6. Don’t edit code.
```

Update prompts:

```text
/claude-api update this project’s prompts for claude-sonnet-5-6. Only fix behavior that I confirm.
```

Start fresh:

```text
/claude-api build a small app that uses claude-sonnet-5-6
```

## About Claude Sonnet 5.6

Claude Sonnet 5.6 is built for well-scoped coding, agent, and enterprise workloads. Typical uses include bug fixes, targeted code generation, data analysis, content creation, visual understanding, and agentic tool use. Adaptive [thinking](https://platform.claude.com/docs/en/build-with-claude/thinking) is always on, and you control its depth with [effort](https://platform.claude.com/docs/en/build-with-claude/effort).
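
A minimal sketch of a request that sets effort, using only the Python standard library. The model ID and the `medium` default come from this page. The endpoint URL, the headers, the `ANTHROPIC_API_KEY` variable, the `low` effort value, the `output_config.effort` field, and the response shape follow the effort guide and API reference. `build_request` and `send` are hypothetical helpers.

```python
import json
import os
import urllib.request

API_URL = "https://api.anthropic.com/v1/messages"
API_VERSION = "2026-10-21"


def build_request(prompt: str, effort: str = "medium", max_tokens: int = 4096) -> dict:
    """Hypothetical helper: build a Messages API request body."""
    return {
        "model": "claude-sonnet-5-6",
        "max_tokens": max_tokens,
        # Effort is passed as output_config.effort.
        # No thinking field is set because adaptive thinking is always on.
        "output_config": {"effort": effort},
        "messages": [{"role": "user", "content": prompt}],
    }


def send(body: dict, api_key: str) -> dict:
    """Hypothetical helper: POST the body and return the parsed JSON reply."""
    request = urllib.request.Request(
        API_URL,
        data=json.dumps(body).encode("utf-8"),
        headers={
            "x-api-key": api_key,
            "anthropic-version": API_VERSION,
            "content-type": "application/json",
        },
        method="POST",
    )
    with urllib.request.urlopen(request) as response:
        return json.load(response)


# Only call the API when a key is available.
if __name__ == "__main__" and os.environ.get("ANTHROPIC_API_KEY"):
    body = build_request("Summarize this bug report in one line.", effort="low")
    reply = send(body, os.environ["ANTHROPIC_API_KEY"])
    # Print text blocks and skip other block types.
    for block in reply["content"]:
        if block["type"] == "text":
            print(block["text"])
```

The body leaves out prefill, forced tool use, and sampling parameters, which are settings that can return a 400 error.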

## Guides

<CardGroup cols={3}>
  <Card title="What’s new" icon="sparkle" href="https://platform.claude.com/docs/en/models/sonnet-5-6/whats-new-sonnet-5-6">
    Review the capabilities and breaking changes in Claude Sonnet 5.6.
  </Card>

  <Card title="Prompting" icon="lightbulb" href="https://platform.claude.com/docs/en/build-with-claude/prompt-engineering/prompting-claude-sonnet-5-6">
    Get the best results from Claude Sonnet 5.6.
  </Card>

  <Card title="Migration" icon="arrows-left-right" href="https://platform.claude.com/docs/en/models/sonnet-5-6/migration-guide">
    Move your code from an earlier model to Claude Sonnet 5.6.
  </Card>
</CardGroup>

## Specifications

### Model IDs

| Platform | Model ID |
| :---- | :---- |
| Claude API | `claude-sonnet-5-6` |
| [Amazon Bedrock (bedrock-runtime)](https://platform.claude.com/docs/en/build-with-claude/claude-on-amazon-bedrock-legacy) | `global.anthropic.claude-sonnet-5-6` |
| [Claude Models on Google Cloud (Google managed)](https://platform.claude.com/docs/en/build-with-claude/claude-models-on-google-cloud/google-managed) | `claude-sonnet-5-6` |
| [Microsoft Foundry](https://platform.claude.com/docs/en/build-with-claude/claude-in-microsoft-foundry) | `claude-sonnet-5-6` |
| [Claude Platform on AWS](https://platform.claude.com/docs/en/build-with-claude/claude-platform-on-aws) | `claude-sonnet-5-6` |
| [Claude Models on Google Cloud (Anthropic managed)](https://platform.claude.com/docs/en/build-with-claude/claude-models-on-google-cloud/anthropic-managed) | `claude-sonnet-5-6` |
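
If your code targets more than one platform, it can help to keep the IDs in one place, since only Amazon Bedrock uses a different string. In this minimal sketch, the IDs come from the table, while the platform keys and the `model_id` helper are hypothetical names.

```python
# Keys are hypothetical labels; values are the model IDs from the table.
MODEL_IDS = {
    "claude-api": "claude-sonnet-5-6",
    "bedrock-runtime": "global.anthropic.claude-sonnet-5-6",
    "google-cloud-google-managed": "claude-sonnet-5-6",
    "microsoft-foundry": "claude-sonnet-5-6",
    "claude-platform-on-aws": "claude-sonnet-5-6",
    "google-cloud-anthropic-managed": "claude-sonnet-5-6",
}


def model_id(platform: str) -> str:
    """Hypothetical helper: return the model ID, rejecting unknown platforms."""
    try:
        return MODEL_IDS[platform]
    except KeyError:
        raise ValueError(f"Unknown platform: {platform}") from None


print(model_id("bedrock-runtime"))  # global.anthropic.claude-sonnet-5-6
```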

### Pricing

| Item | Price |
| :---- | :---- |
| Input | $2 / MTok |
| Output | $10 / MTok |
| [5m cache write](https://platform.claude.com/docs/en/build-with-claude/prompt-caching) | $2.50 / MTok |
| [1h cache write](https://platform.claude.com/docs/en/build-with-claude/prompt-caching) | $4 / MTok |
| [Cache read](https://platform.claude.com/docs/en/build-with-claude/prompt-caching) | $0.10 / MTok |
| [Batch API](https://platform.claude.com/docs/en/build-with-claude/batch-processing) | 50% discount on input and output |

[Full price list](https://platform.claude.com/docs/en/about-claude/pricing)
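
A rough cost estimate multiplies each token count by its rate and divides by one million. This minimal sketch uses the rates in the table. The category keys, the `estimate_cost` helper, and the sample token counts are hypothetical.

```python
from decimal import Decimal

# USD per million tokens (MTok). Keys are hypothetical labels.
RATES = {
    "input": Decimal("2"),
    "output": Decimal("10"),
    "cache_write_5m": Decimal("2.50"),
    "cache_write_1h": Decimal("4"),
    "cache_read": Decimal("0.10"),
}


def estimate_cost(tokens: dict) -> Decimal:
    """Hypothetical helper: estimate USD cost from token counts per category."""
    total = Decimal(0)
    for kind, count in tokens.items():
        rate = RATES[kind]
        total += rate * count
    return total / 1_000_000


# Hypothetical usage: a small new prompt on top of a large cached prefix.
usage = {"input": 20_000, "cache_read": 100_000, "output": 2_000}
print(f"${estimate_cost(usage):.2f}")  # $0.07
```

`Decimal` keeps rates such as $0.10 exact, which binary floats cannot.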

### Capabilities

| Feature | Value |
| :---- | :---- |
| [Context window](https://platform.claude.com/docs/en/build-with-claude/context-windows) | 1M tokens |
| Max output | 128K tokens |
| [Thinking](https://platform.claude.com/docs/en/build-with-claude/thinking) | Adaptive (always on) |
| [Default effort](https://platform.claude.com/docs/en/build-with-claude/effort) | `medium` |
| Comparative latency | Fast |
| Input → output | Text and images → text |
| Reliable knowledge cutoff | Oct 2026 |
| Training data cutoff | Oct 2026 |
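
The context window and max output limits together bound how much a response can contain. This minimal sketch assumes that 1M means 1,000,000 tokens, that 128K means 128,000 tokens, and that the prompt and the output share the context window. `output_budget` is a hypothetical helper.

```python
# Assumptions: decimal readings of 1M and 128K.
CONTEXT_WINDOW = 1_000_000
MAX_OUTPUT = 128_000


def output_budget(prompt_tokens: int, requested: int) -> int:
    """Hypothetical helper: cap the requested output at both limits."""
    # Assumption: prompt and output share the same context window.
    room = CONTEXT_WINDOW - prompt_tokens
    if room <= 0:
        raise ValueError("Prompt leaves no room for output")
    return min(requested, MAX_OUTPUT, room)


print(output_budget(10_000, 200_000))   # 128000 (capped by max output)
print(output_budget(950_000, 128_000))  # 50000 (capped by the context window)
```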

### Availability

| Feature | Value |
| :---- | :---- |
| [Status](https://platform.claude.com/docs/en/about-claude/model-deprecations) | Active (latest) |
| Released | December 21, 2026 |
| Retirement | Not sooner than December 21, 2027 |
| Platforms | Claude API, [Amazon Bedrock (bedrock-runtime)](https://platform.claude.com/docs/en/build-with-claude/claude-on-amazon-bedrock-legacy), [Claude Models on Google Cloud (Google managed)](https://platform.claude.com/docs/en/build-with-claude/claude-models-on-google-cloud/google-managed), [Microsoft Foundry](https://platform.claude.com/docs/en/build-with-claude/claude-in-microsoft-foundry), [Claude Platform on AWS](https://platform.claude.com/docs/en/build-with-claude/claude-platform-on-aws), [Claude Models on Google Cloud (Anthropic managed)](https://platform.claude.com/docs/en/build-with-claude/claude-models-on-google-cloud/anthropic-managed) |

## Compare models

| Model | Context | Max output | Price / MTok | Latency | Thinking | Default effort | Knowledge cutoff |
| :---- | :---- | :---- | :---- | :---- | :---- | :---- | :---- |
| [Claude Fable 5.2](https://platform.claude.com/docs/en/models/fable-5-2/overview) | 1M | 128K | $8 / $40 | Moderate | Adaptive (always on) | `high` | Jun 2026 |
| [Claude Opus 5.6](https://platform.claude.com/docs/en/models/opus-5-6/overview) | 1M | 128K | $4 / $20 | Moderate | Adaptive (always on) | `medium` | Oct 2026 |
| **Claude Sonnet 5.6** (this model) | 1M | 128K | $2 / $10 | Fast | Adaptive (always on) | `medium` | Oct 2026 |
| [Claude Haiku 5.5](https://platform.claude.com/docs/en/models/haiku-5-5/overview) | 1M | 128K | From $0.10 / $0.50 | Fastest | Adaptive | `medium` | Jun 2026 |

* **Context:** 1M tokens is roughly 555k words or 2.5M Unicode characters on the current tokenizer (introduced with Claude Opus 4.7); models before it fit about 750k words in 1M tokens. 200k tokens is roughly 150k words.
* **Max output:** Synchronous Messages API limit. On the Message Batches API, Claude Opus 5.5, Claude Opus 5, Claude Sonnet 5.5, Claude Sonnet 5, Claude Haiku 5.5, Claude Opus 4.8, Claude Opus 4.7, Claude Opus 4.6, and Claude Sonnet 4.6 support up to 300k output tokens with the output-300k-2026-03-24 beta header.
* **Price / MTok:** Input / output, base price per million tokens. Batch API requests are 50% off; prompt caching reads cost 10% of the base input price (2.5% on Claude Fable 5.2, Claude Mythos 5.2, Claude Fable 5.1, and Claude Mythos 5.1, 5% on Claude Opus 5.6, Claude Opus 5.5, Claude Sonnet 5.6, and Claude Sonnet 5.5). See Pricing for the full list.
* **Latency:** Comparative latency, relative to the current lineup, as published in the models overview. Actual latency depends on prompt length, output length, and thinking effort.
* **Thinking:** Adaptive thinking lets the model decide how much to think, steered by effort. Extended thinking is the manual budget\_tokens mode on earlier models.
* **Default effort:** The effort parameter’s default on the Claude API. Models without a value don’t support the parameter.
* **Knowledge cutoff:** Reliable knowledge cutoff: the date through which the model’s knowledge is most extensive and reliable.
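
The context and price notes can be turned into quick estimates. This minimal sketch uses the word ratios, base input prices, and cache read percentages from this section. It assumes the words-to-tokens ratio scales linearly, which is only an approximation for real text, and both helper functions are hypothetical.

```python
from decimal import Decimal

# Approximate words per 1M tokens for each tokenizer generation.
WORDS_PER_MTOK = {"current": 555_000, "earlier": 750_000}


def estimate_tokens(words: int, tokenizer: str = "current") -> int:
    """Hypothetical helper. Assumption: tokens scale linearly with words."""
    return round(words * 1_000_000 / WORDS_PER_MTOK[tokenizer])


def cache_read_price(input_price: str, percent: str) -> Decimal:
    """Hypothetical helper: cache read price per MTok as a share of input price."""
    return Decimal(input_price) * Decimal(percent) / 100


print(estimate_tokens(100_000))             # 180180
print(estimate_tokens(100_000, "earlier"))  # 133333
print(f"${cache_read_price('2', '5'):.2f}")    # $0.10 (Claude Sonnet 5.6)
print(f"${cache_read_price('4', '5'):.2f}")    # $0.20 (Claude Opus 5.6)
print(f"${cache_read_price('8', '2.5'):.2f}")  # $0.20 (Claude Fable 5.2)
```

The same text uses about 30% more tokens on the current tokenizer, depending on the content, which matters when comparing per-token prices with earlier models.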

## Reference

<CardGroup cols={3}>
  <Card title="Request requirements" icon="check" href="https://platform.claude.com/docs/en/models/sonnet-5-6/migration-guide#request-requirements">
    Settings that can return a 400 error, such as forced tool use, prefill, and sampling parameters.
  </Card>

  <Card title="Preserved thinking" icon="brain" href="https://platform.claude.com/docs/en/build-with-claude/preserved-thinking">
    Why editing earlier turns can return a 400 error when you send thinking blocks back.
  </Card>

  <Card title="System prompt" icon="text" href="https://platform.claude.com/docs/en/release-notes/system-prompts/claude-sonnet-5-6">
    The system prompt Claude Sonnet 5.6 uses on claude.ai and the Claude apps.
  </Card>

  <Card title="Choosing the right model" icon="compass" href="https://platform.claude.com/docs/en/about-claude/models/choosing-a-model">
    How to weigh capabilities, speed, and cost.
  </Card>

  <Card title="Model IDs and versioning" icon="fingerprint" href="https://platform.claude.com/docs/en/about-claude/models/model-ids-and-versions">
    How model IDs, aliases, and pinned snapshots work.
  </Card>

  <Card title="Models API" icon="code" href="https://platform.claude.com/docs/en/api/models/list">
    How to query a model’s limits and capabilities from code.
  </Card>
</CardGroup>

## Additional resources

<CardGroup cols={3}>
  <Card title="System card" icon="file" href="https://www.anthropic.com/document/claude-opus-5-6-sonnet-5-6-system-card">
    Safety evaluations and deployment decisions for Claude Sonnet 5.6.
  </Card>

  <Card title="Announcement" icon="rocket" href="https://www.anthropic.com/claude-opus-5-6-and-sonnet-5-6">
    The Claude Sonnet 5.6 launch post on anthropic.com.
  </Card>
</CardGroup>